<!-- Copyright 2026 Anthropic PBC -->
<!-- SPDX-License-Identifier: Apache-2.0 -->

# CMA API — verified command shapes

> Source: platform.claude.com/docs/en/managed-agents/* (read 2026-06-14; refreshed against the live docs 2026-09-21 — shapes added in that refresh come from the docs and have not been run yet). If a call fails on a field name, the **live docs win** — check, adapt, retry once.
> Two equivalent surfaces: `ant` CLI (`brew install anthropics/tap/ant`) and curl. The Python/TS SDKs mirror these exactly (`client.beta.<resource>.<verb>`).

## Setup (every terminal)

Keep key entry as low-friction as possible. **First check whether `ANTHROPIC_API_KEY` is already set in the shell env**: many founders already have it exported, or will happily set it that way (`export ANTHROPIC_API_KEY=…` in their own terminal). If it's there, skip the ask entirely and copy it into `.env` without printing it.

Otherwise pre-create `./my-agent/.env` with the Write tool (content: a single `ANTHROPIC_API_KEY=` placeholder line; a shell `> .env` redirect is typically permission-blocked), `chmod 600` it, add it to `.gitignore`, and have the founder paste the key into the file via its **absolute path** (their terminal's cwd isn't yours).

The only hard rule: the key never lands in the chat or an exported transcript. If it does, tell them to rotate it.

```bash
set -a; source .env; set +a      # ANTHROPIC_API_KEY=sk-ant-...  (founder-created at platform.claude.com → API keys)
BASE=https://api.anthropic.com/v1
H=(-H "x-api-key: $ANTHROPIC_API_KEY" -H "anthropic-version: 2023-06-01" \
   -H "anthropic-beta: managed-agents-2026-04-01" -H "content-type: application/json")
```
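
One way to handle the "key is already exported" branch without echoing the key, as a minimal sketch. The function name is hypothetical. The write may hit the same permission prompt as a shell redirect; if so, fall back to the placeholder file.

```python
import os


def copy_key_to_env_file(project_dir="my-agent"):  # hypothetical helper
    """Copy an exported key into <project_dir>/.env and return its absolute path.

    Returns None when the key is not set, so the caller can use the placeholder flow.
    """
    key = os.environ.get("ANTHROPIC_API_KEY")
    if not key:
        return None
    os.makedirs(project_dir, exist_ok=True)
    path = os.path.abspath(os.path.join(project_dir, ".env"))
    # O_EXCL refuses to overwrite an existing .env; 0o600 is the chmod 600 mode.
    fd = os.open(path, os.O_WRONLY | os.O_CREAT | os.O_EXCL, 0o600)
    with os.fdopen(fd, "w") as f:
        f.write(f"ANTHROPIC_API_KEY={key}\n")
    return path  # only the path is returned, never the key
```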

When the founder creates the key, have them note **which workspace it belongs to** — every object created with it lands in that workspace, and the Console only shows the workspace currently selected (this is the answer to "I can't see it in the Console").

Save every returned id into `IDS.env` immediately (`echo "AGENT_ID=..." >> IDS.env`). Load it with `set -a; source IDS.env; set +a` so child processes (python parsers, scripts) see the variables. Make every launch step read `IDS.env` first and skip objects that already exist, so a failed step can be re-run without creating duplicates. For readable errors, add `-o /tmp/resp.json -w '%{http_code}\n'` to the curl call (body goes to the file, status code to the terminal). **Parse responses with python, not jq**: session payloads embed the agent's `system` prompt with literal newlines/control characters that jq rejects:

```bash
python3 -c "import json,sys; d=json.JSONDecoder(strict=False).decode(open('/tmp/resp.json').read()); print(d['id'])"
```
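
A minimal sketch of the skip-if-exists rule, assuming `IDS.env` holds plain unquoted `KEY=VALUE` lines. `load_ids`, `ensure_id` and the `create` callback (whatever performs the create call and returns the new id) are hypothetical names.

```python
import os


def load_ids(path="IDS.env"):  # hypothetical helper
    """Read KEY=VALUE lines; a later line overrides an earlier one, as `source` would."""
    ids = {}
    if os.path.exists(path):
        with open(path) as f:
            for line in f:
                key, sep, value = line.strip().partition("=")
                if sep and not key.startswith("#"):
                    ids[key] = value
    return ids


def ensure_id(key, create, path="IDS.env"):  # hypothetical helper
    """Return the saved id for `key`, calling `create()` only when none is saved."""
    saved = load_ids(path).get(key)
    if saved:
        return saved  # object already exists: skip the create call
    new_id = create()
    with open(path, "a") as f:  # append right away so a later failure keeps the id
        f.write(f"{key}={new_id}\n")
    return new_id
```

If `create()` raises, nothing is written, so the re-run retries that step only.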

## Pick a model

```bash
# ${H[@]:0:4} = the first two -H pairs (x-api-key + anthropic-version), no beta header
curl -sS "$BASE/models" "${H[@]:0:4}" | jq -r '.data[].id'
```
Default to the newest Opus-class model. Pick a Sonnet-class model when speed or run cost matters more for the use case (high-frequency runs, latency-sensitive paths, or the founder asks for cheaper/faster). Fast mode: pass `model` as `{"id":"claude-opus-5-5","speed":"fast"}` (Opus 5.5, Opus 5 and Opus 4.8 only). The same object form also takes `effort` (`low`…`max`) and `inference_geo` (`"us"` | `"global"`, Claude 4.6 and later models).
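
A rough sketch of picking the model from the `/models` response and building the object form. It assumes the list is ordered newest first and reads the family from each model's `line` field; both function names are hypothetical.

```python
def pick_model(models_resp, family="opus"):  # hypothetical helper
    """Return the first id whose `line` is `family`."""
    # Assumption: `data` is ordered newest first; check the live response.
    for model in models_resp["data"]:
        if model.get("line") == family:
            return model["id"]
    raise LookupError(f"no {family}-class model visible to this key")


def model_object(model_id, **options):  # hypothetical helper
    """Build the object form of `model`, rejecting option names not listed here."""
    unknown = set(options) - {"speed", "effort", "inference_geo"}
    if unknown:
        raise ValueError(f"unexpected model options: {sorted(unknown)}")
    return {"id": model_id, **options}
```

It does not check per-model support, so `speed="fast"` still needs one of the Opus versions named here.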

## 1. Agent (versioned; create once)

```bash
# curl
curl -sS --fail-with-body "$BASE/agents" "${H[@]}" -d @agent.json
# ant
ant beta:agents create --name "..." --model '{id: claude-opus-5-5}' \
  --system "..." --tool '{type: agent_toolset_20260401}'
```
`agent.json` fields: `name` (required), `model` (required), `system`, `tools`, `mcp_servers`, `skills`, `multiagent`, `description`, `metadata`.
Response: save `id` AND `version` (starts at 1).

**Update** creates a new version. `version` is optional: pass the current one as a concurrency guard (409 on mismatch), or omit it for last-write-wins. Arrays are FULL replacements; omitted fields are preserved:
```bash
curl -sS --fail-with-body "$BASE/agents/$AGENT_ID" "${H[@]}" \
  -d '{"version": '$AGENT_VERSION', "system": "...new instructions..."}'
ant beta:agents update --agent-id "$AGENT_ID" --version "$AGENT_VERSION" --system "..."
```
Then set `AGENT_VERSION` in `IDS.env` to the returned version.
Versions list: `GET $BASE/agents/$AGENT_ID/versions` · Archive: `POST $BASE/agents/$AGENT_ID/archive`.
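
Because arrays are replaced whole, adding one tool is a read-modify-write. A sketch with the version guard and one retry on 409, assuming `GET /agents/:id` returns the agent with its `version` and that returned arrays can be sent back unchanged. `api_call`, `update_agent` and `edit` are hypothetical names.

```python
import json
import os
import urllib.error
import urllib.request

BASE = "https://api.anthropic.com/v1"


def api_call(method, path, body=None):  # hypothetical helper
    """Send one request and return (status, parsed JSON), including for HTTP errors."""
    req = urllib.request.Request(
        BASE + path,
        method=method,
        data=None if body is None else json.dumps(body).encode(),
        headers={
            "x-api-key": os.environ["ANTHROPIC_API_KEY"],
            "anthropic-version": "2023-06-01",
            "anthropic-beta": "managed-agents-2026-04-01",
            "content-type": "application/json",
        },
    )
    try:
        with urllib.request.urlopen(req) as resp:
            status, raw = resp.status, resp.read()
    except urllib.error.HTTPError as err:
        status, raw = err.code, err.read()
    return status, json.JSONDecoder(strict=False).decode(raw.decode())


def update_agent(agent_id, edit, call=api_call, attempts=2):  # hypothetical helper
    """Apply edit(agent) -> changed fields, guarded by version; return the new version."""
    path = f"/agents/{agent_id}"
    for _ in range(attempts):
        status, agent = call("GET", path)  # assumption: this GET returns the agent
        if status != 200:
            raise RuntimeError(f"fetch failed: {status} {agent}")
        status, resp = call("POST", path, {**edit(agent), "version": agent["version"]})
        if status == 409:
            continue  # someone updated in between: re-fetch and recompute the edit
        if status >= 400:
            raise RuntimeError(f"update failed: {status} {resp}")
        return resp["version"]
    raise RuntimeError("version conflict persisted")
```

Usage: `update_agent(agent_id, lambda a: {"tools": a["tools"] + [new_tool]})`. Recomputing `edit` on the fresh copy keeps the other writer's changes instead of overwriting them.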

### Tool config patterns

```jsonc
// Fragments of agent.json: take the patterns you need and strip the comments before sending.
"tools": [
  {"type": "agent_toolset_20260401"},                                  // all 8 tools, always_allow
  {"type": "agent_toolset_20260401",                                   // gate bash behind approval
   "default_config": {"permission_policy": {"type": "always_allow"}},
   "configs": [{"name": "bash", "permission_policy": {"type": "always_ask"}}]},
  {"type": "agent_toolset_20260401",                                   // limit what the web tools can reach
   // allowed_domains OR blocked_domains per entry; plain hostnames; covers subdomains
   "configs": [{"type": "web_search", "name": "web_search", "allowed_domains": ["example.com"]},
               {"type": "web_fetch",  "name": "web_fetch",  "allowed_domains": ["example.com"]}]},
  {"type": "mcp_toolset", "mcp_server_name": "linear",                 // MCP tools (default always_ask)
   "default_config": {"permission_policy": {"type": "always_allow"}}},
  {"type": "custom", "name": "get_weather", "description": "...",      // client-executed
   "input_schema": {"type": "object", "properties": {...}, "required": [...]}}
],
"mcp_servers": [{"type": "url", "name": "linear", "url": "https://mcp.linear.app/mcp"}],
"skills": [{"type": "anthropic", "skill_id": "xlsx"},                  // xlsx | docx | pptx | pdf
           {"type": "custom", "skill_id": "skill_abc123", "version": "latest"}],
"multiagent": {"type": "coordinator", "agents": [{"type": "agent", "id": "agent_..."}]}
```
Built-in tool names: `bash read write edit glob grep web_fetch web_search`. Disable one: `configs:[{"name":"web_fetch","enabled":false}]`.
Permission policy types: `always_allow` · `always_ask` · `auto` (the server evaluates each call and runs it, denies it, or pauses for approval — not a human checkpoint; keep `always_ask` on anything a person must review).
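
A sketch that combines these patterns into one complete `agent.json` (bash gated, `web_fetch` off, one MCP server) and checks it for two easy mistakes before sending. The agent name, system text and `lint_agent` are hypothetical; the check assumes `mcp_server_name` must match a `mcp_servers[].name`.

```python
import json

BUILTINS = {"bash", "read", "write", "edit", "glob", "grep", "web_fetch", "web_search"}

agent = {
    "name": "digest-agent",  # hypothetical name
    "model": {"id": "claude-opus-5-5"},
    "system": "Write the weekly digest.",  # hypothetical prompt
    "tools": [
        {
            "type": "agent_toolset_20260401",
            "default_config": {"permission_policy": {"type": "always_allow"}},
            "configs": [
                {"name": "bash", "permission_policy": {"type": "always_ask"}},
                {"name": "web_fetch", "enabled": False},
            ],
        },
        {"type": "mcp_toolset", "mcp_server_name": "linear"},  # default always_ask
    ],
    "mcp_servers": [{"type": "url", "name": "linear", "url": "https://mcp.linear.app/mcp"}],
}


def lint_agent(cfg):  # hypothetical helper
    """Return a list of problems; an empty list means these two checks passed."""
    servers = {s["name"] for s in cfg.get("mcp_servers", [])}
    problems = []
    for tool in cfg.get("tools", []):
        if tool["type"] in BUILTINS:
            problems.append(f"{tool['type']}: use the agent_toolset_20260401 wrapper")
        # Assumption: the toolset must name a server declared in mcp_servers.
        if tool["type"] == "mcp_toolset" and tool["mcp_server_name"] not in servers:
            problems.append(f"{tool['mcp_server_name']}: not declared in mcp_servers")
    return problems


assert not lint_agent(agent)
print(json.dumps(agent, indent=2))  # redirect this output to agent.json
```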

## 2. Environment (reusable; not versioned)

```bash
curl -sS --fail-with-body "$BASE/environments" "${H[@]}" -d '{
  "name": "<name>-env",
  "config": {"type": "cloud", "networking": {"type": "unrestricted"},
             "packages": {"pip": ["pandas"], "npm": []}}}'
ant beta:environments create --name "<name>-env" --config '{type: cloud, networking: {type: unrestricted}}'
```
Limited networking: `{"type":"limited","allowed_hosts":["api.example.com","*.example.com"],"allow_mcp_servers":true,"allow_package_managers":true}` (booleans default false; hostnames only, no scheme). If the environment sets `packages`, `limited` networking needs `"allow_package_managers":true` or the create is a 400.
Package managers: `apt cargo gem go npm pip` (cached across sessions). Names unique per workspace.
List/retrieve/archive/delete: standard verbs on `$BASE/environments[/:id][/archive]` (delete only if no sessions reference it).
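
A minimal sketch that builds a `limited` environment body so the `packages` rule and the no-scheme rule can't be missed. `limited_env` and the sample name are hypothetical.

```python
import json


def limited_env(name, hosts, packages=None, allow_mcp=False):  # hypothetical helper
    """Build the create body for a cloud environment with limited networking."""
    bad = [h for h in hosts if "://" in h]
    if bad:
        raise ValueError(f"hostnames only, no scheme: {bad}")
    config = {
        "type": "cloud",
        "networking": {
            "type": "limited",
            "allowed_hosts": list(hosts),
            "allow_mcp_servers": allow_mcp,
            # Setting `packages` without this flag makes the create a 400.
            "allow_package_managers": bool(packages),
        },
    }
    if packages:
        config["packages"] = packages
    return {"name": name, "config": config}


print(json.dumps(limited_env("demo-env", ["api.example.com"], {"pip": ["pandas"]})))
```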

## 3. Session (one run; sandbox provisioned at create, work starts on first event)

```bash
# agent: a string id means the latest version
# vault_ids, resources: optional (resources: memory_store / file / github_repository)
# Keep comments out of the -d body; it is sent as raw JSON.
curl -sS --fail-with-body "$BASE/sessions" "${H[@]}" -d '{
  "agent": "'"$AGENT_ID"'",
  "environment_id": "'"$ENV_ID"'",
  "title": "first run",
  "vault_ids": [],
  "resources": []
}'
ant beta:sessions create --agent "$AGENT_ID" --environment-id "$ENV_ID" --title "first run"
```
Pin a version: `"agent": {"type":"agent","id":"...","version":1}`.
Attach memory: `"resources":[{"type":"memory_store","memory_store_id":"memstore_...","access":"read_write","instructions":"..."}]` (creation-time only).

Optional on the same body: `initial_events` (up to 50 `user.message` / `user.define_outcome` events — the session is created already `running`, no separate send), and `agent` as `{"type":"agent_with_overrides","id":"...","model":{...}}` to swap `model`/`system`/`tools`/`mcp_servers`/`skills` for one session without versioning the agent.
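
A sketch of a create-and-start body using both options. `session_body` and the sample ids are hypothetical, and it assumes the override's `model` takes the same `{"id": ...}` object form as the agent's.

```python
import json


def session_body(agent_id, env_id, events, model_id=None):  # hypothetical helper
    """Build a session-create body that starts running without a separate send."""
    if len(events) > 50:
        raise ValueError("initial_events takes at most 50 events")
    agent = agent_id  # plain string: latest version, no overrides
    if model_id:
        # Assumption: the override uses the object form of `model`.
        agent = {"type": "agent_with_overrides", "id": agent_id, "model": {"id": model_id}}
    return {"agent": agent, "environment_id": env_id, "initial_events": events}


kickoff = {"type": "user.message", "content": [{"type": "text", "text": "Start the run."}]}
print(json.dumps(session_body("agent_demo", "env_demo", [kickoff], "claude-opus-5-5")))
```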

Statuses: `idle` (waiting — sessions created without `initial_events` start here; a run that finishes returns here) · `running` · `rescheduling` · `terminated` (unrecoverable error, or archived).
Retrieve: `GET $BASE/sessions/$SESSION_ID` (read `.status`, `.usage`, `.outcome_evaluations[]`).
List: `GET $BASE/sessions?agent_id=$AGENT_ID` · Archive: `POST .../archive` (not while running — interrupt first) · Delete: `DELETE $BASE/sessions/$SESSION_ID`.
Mid-session you can update a session's `agent.tools`/`agent.mcp_servers` (session-local, full replacement, session must be `idle`): `POST $BASE/sessions/$SESSION_ID` with `{"agent":{"tools":[...],"mcp_servers":[...]}}`.

## 4. Kickoff events

**Outcome kickoff (default)** — task + definition of done + retry budget in one move; agent starts immediately:
```bash
EVT=$(jq -n --rawfile task first_prompt.txt --rawfile rubric outcome.md \
  '{type:"user.define_outcome", description:$task,
    rubric:{type:"text", content:$rubric}, max_iterations:3}')      # default 3, max 20
curl -sS --fail-with-body "$BASE/sessions/$SESSION_ID/events" "${H[@]}" -d "{\"events\":[$EVT]}"
# quoted 'YAML' delimiter: backticks and $ in the rubric are not expanded by the shell
ant beta:sessions:events send --session-id "$SESSION_ID" <<'YAML'
events:
  - type: user.define_outcome
    description: <task>
    rubric: {type: text, content: "<rubric markdown>"}
    max_iterations: 3
YAML
```
File rubric instead: upload the rubric through the Files API first (`POST $BASE/files`; out of beta, no extra beta header), then pass its id as `"rubric":{"type":"file","file_id":"file_..."}`.

**Plain message kickoff / steering / resume** (steering mid-run is allowed; the agent picks it up at the next turn boundary):
```bash
curl -sS --fail-with-body "$BASE/sessions/$SESSION_ID/events" "${H[@]}" \
  -d '{"events":[{"type":"user.message","content":[{"type":"text","text":"..."}]}]}'
```

**Interrupt + redirect:** send `{"type":"user.interrupt"}` then a `user.message` in the same `events` array.
**Tool confirmation** (when `session.status_idle` has `stop_reason.type == "requires_action"`):
`{"type":"user.tool_confirmation","tool_use_id":"<event id>","result":"allow"|"deny","deny_message":"..."}`.
**Custom tool result:** `{"type":"user.custom_tool_result","custom_tool_use_id":"<id>","content":[{"type":"text","text":"..."}]}`.
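
Hand-quoting free text into these payloads breaks on quotes and newlines. A small sketch that builds the full `events` bodies with `json.dumps` instead; the function names are hypothetical, and sending `deny_message` only with a denial is an assumption.

```python
import json


def text(s):
    """Wrap a string in the content-block list the events use."""
    return [{"type": "text", "text": s}]


def interrupt_and_redirect(message):  # hypothetical helper
    # Order matters: the interrupt comes first, then the new instruction.
    return {"events": [{"type": "user.interrupt"},
                       {"type": "user.message", "content": text(message)}]}


def confirm_tool(event_id, allow, reason=None):  # hypothetical helper
    event = {"type": "user.tool_confirmation", "tool_use_id": event_id,
             "result": "allow" if allow else "deny"}
    if not allow and reason:
        event["deny_message"] = reason  # assumption: only sent with "deny"
    return {"events": [event]}


def custom_tool_result(tool_use_id, output):  # hypothetical helper
    return {"events": [{"type": "user.custom_tool_result",
                        "custom_tool_use_id": tool_use_id, "content": text(output)}]}


print(json.dumps(interrupt_and_redirect('Stop and fix the "summary" section first.')))
```

Pipe the printed JSON into the events call with `-d @-`.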

## 5. Watch the run

```bash
# SSE stream — open BEFORE sending events; only post-open events are delivered. -N = don't buffer.
curl -sS -N --fail-with-body "$BASE/sessions/$SESSION_ID/events/stream" "${H[@]}" -H "accept: text/event-stream"
# Poll instead (python, NOT jq — the embedded system prompt breaks jq):
curl -sS "$BASE/sessions/$SESSION_ID" "${H[@]}" -o /tmp/sess.json
python3 -c "import json; d=json.JSONDecoder(strict=False).decode(open('/tmp/sess.json').read()); print(d['status'], [e.get('result') for e in d.get('outcome_evaluations',[])])"
# Full history (filterable): GET $BASE/sessions/$SESSION_ID/events?types[]=agent.tool_use
```
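
A minimal polling loop, as a sketch: any fetch or parse error stops it instead of being swallowed. `wait_until_settled`, the `fetch` callback (returns the raw body of `GET $BASE/sessions/$SESSION_ID`) and the interval/timeout defaults are hypothetical.

```python
import json
import time


def wait_until_settled(fetch, interval=15, timeout=1800, sleep=time.sleep):  # hypothetical helper
    """Poll until the session is idle or terminated and return the parsed session."""
    waited = 0
    while True:
        # No try/except: a bad response must fail loudly, not look like "still running".
        sess = json.JSONDecoder(strict=False).decode(fetch())
        status = sess["status"]
        results = [e.get("result") for e in sess.get("outcome_evaluations") or []]
        print(status, results, flush=True)
        if status in ("idle", "terminated"):
            return sess
        if waited >= timeout:
            raise TimeoutError(f"still {status} after {waited}s")
        sleep(interval)
        waited += interval
```

Start it only once the session shows `running`, since a session that hasn't picked up its kickoff is also `idle`. A return on `idle` still needs the `stop_reason` check to tell "done" from "waiting on you".
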
Run the first poll in the foreground and confirm it parses before putting the loop in a background task — a poller that errors silently every iteration looks like "still running" for ten minutes.
Narrate: `agent.message` (text), `agent.tool_use` (name), `span.outcome_evaluation_end` (`result` + `explanation`), `session.status_idle` (`stop_reason`: `end_turn` = done, `requires_action` = answer it, `budget_reached` = the session hit its budget — raise or remove the budget to resume), `session.error`.
Outcome results: `satisfied` · `needs_revision` · `max_iterations_reached` · `failed` · `interrupted`.
Runs of 8–10+ minutes are normal; tell the founder so up front. Also hand them the Console sessions view for the key's workspace so they can watch the run there.
Optional, founder-run: `ant beta:sessions connect $SESSION_ID` (`ant` 1.32.0 or later) follows the run live in **their own terminal**, where they can also send messages and answer tool confirmations; `--web` opens the Console session viewer locally instead. It needs an interactive terminal, so it is not a command to run from here — scripts keep using the stream/poll calls above. Their terminal needs the same key exported, or an `ant auth login` into the key's workspace.
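
A sketch of turning the SSE stream into narration lines. It assumes each event arrives as one `data:` line of JSON with a `type` field, and that `agent.message` carries the same `content` blocks as `user.message`; `narrate` and `follow` are hypothetical names.

```python
import json


def narrate(line):  # hypothetical helper
    """Return a short description of one SSE line, or None if there is nothing to say."""
    if not line.startswith("data:"):
        return None  # skip `event:` lines, comments and blank separators
    payload = line[len("data:"):].strip()
    if not payload:
        return None
    event = json.JSONDecoder(strict=False).decode(payload)
    kind = event.get("type")
    if kind == "agent.message":
        # Assumption: text lives in content[].text
        return "".join(block.get("text", "") for block in event.get("content", []))
    if kind == "agent.tool_use":
        return f"tool: {event.get('name')}"
    if kind == "span.outcome_evaluation_end":
        return f"outcome: {event.get('result')} ({event.get('explanation')})"
    if kind == "session.status_idle":
        return f"idle: {(event.get('stop_reason') or {}).get('type')}"
    if kind == "session.error":
        return f"error: {payload}"
    return None


def follow(lines):  # hypothetical helper
    """Print narration for an iterable of SSE lines, such as sys.stdin."""
    for line in lines:
        message = narrate(line)
        if message:
            print(message, flush=True)
```

Saved as `watch.py` (hypothetical name), pipe the stream command into `python3 -c "import sys, watch; watch.follow(sys.stdin)"`.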

## 6. Outputs

The agent writes to `/mnt/session/outputs/`. **List files only after the session's `status` is `idle`**: output files are re-finalized under a new `file_id` when the run settles, so an ID captured mid-run can 404 on `/content`. If a download 404s, re-list; the file is still there under a fresh ID.
```bash
curl -sS "$BASE/files?scope_id=$SESSION_ID" "${H[@]}" | jq -r '.data[] | "\(.id) \(.filename)"'
curl -sS "$BASE/files/$FILE_ID/content" "${H[@]}" -o output.md
ant beta:files list --scope-id "$SESSION_ID" --beta managed-agents-2026-04-01 ; ant files download --file-id "$FILE_ID" --output output.md
```
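
The re-list-on-404 rule as a sketch. `fetch_outputs` and its two callbacks are hypothetical: `list_files()` returns the `data` array of the list call, and `get_content(file_id)` returns `(status, bytes)` from `/content`.

```python
def fetch_outputs(list_files, get_content):  # hypothetical helper
    """Return [(filename, bytes)], re-listing once if a download 404s."""
    for attempt in range(2):
        outputs = []
        for entry in list_files():
            name = entry["filename"]
            status, data = get_content(entry["id"])
            if status == 404 and attempt == 0:
                break  # re-list: the file is still there under a fresh id
            if status != 200:
                raise RuntimeError(f"{name}: HTTP {status}")
            outputs.append((name, data))
        else:
            return outputs
```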

## 7. Memory store (optional)

```bash
curl -sS "$BASE/memory_stores" "${H[@]}" -d '{"name":"<name>-memory","description":"<what it holds — shown to the agent>"}'
# seed: POST $BASE/memory_stores/$MEMSTORE_ID/memories  {"path":"/context.md","content":"..."}
# attach: session/deployment "resources" array (see §3). Mounted under /mnt/memory/<store-name-slug>/ (exact path: mount_path on the resource).
```
Beta header: the docs' memory-store examples now send `anthropic-beta: agent-memory-2026-07-22` on `/v1/memory_stores…` calls **in place of** `managed-agents-2026-04-01` (the SDKs and `ant` do this for you; sending both on one call is a 400). If a raw memory-store call here is rejected on its beta header, swap that one value for that call — replace, never append. Attaching a store is a session call and keeps `managed-agents-2026-04-01`.
Limits: 100kB/memory, 10,000 memories/store, 8 stores/session. Access is `read_write` by default — the agent can update the store across runs (the usual choice for state that accumulates); use `read_only` only for reference material the agent shouldn't modify.
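
A sketch of choosing exactly one beta value per call, following the docs' current examples; `headers_for` is a hypothetical name and the path-prefix test is an assumption.

```python
def headers_for(path, api_key):  # hypothetical helper
    """Return request headers with a single anthropic-beta value for this path."""
    # Assumption: every memory-store call starts with this prefix.
    if path.startswith("/v1/memory_stores"):
        beta = "agent-memory-2026-07-22"
    else:
        beta = "managed-agents-2026-04-01"  # includes sessions that attach a store
    return {
        "x-api-key": api_key,
        "anthropic-version": "2023-06-01",
        "anthropic-beta": beta,  # one value: replaced, never appended
        "content-type": "application/json",
    }
```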

## 8. Vault + credential (optional; only when a credential is in hand)

```bash
VAULT_ID=$(curl -sS "$BASE/vaults" "${H[@]}" -d '{"display_name":"<founder name>"}' | jq -r .id)
# MCP bearer:   {"display_name":"Linear key","auth":{"type":"static_bearer","mcp_server_url":"https://mcp.linear.app/mcp","token":"..."}}
# MCP OAuth:    {"auth":{"type":"mcp_oauth","mcp_server_url":"...","access_token":"...","expires_at":"...","refresh":{...}}}
# Env var:      {"auth":{"type":"environment_variable","secret_name":"NOTION_API_KEY","secret_value":"...",
#                "networking":{"type":"limited","allowed_hosts":["api.notion.com"]}}}
curl -sS "$BASE/vaults/$VAULT_ID/credentials" "${H[@]}" -d @cred.json
# use: pass "vault_ids": ["'$VAULT_ID'"] at session/deployment creation
```
Secrets are write-only. Credential `mcp_server_url` must point at the same server as the agent's `mcp_servers[].url` — the two are normalized before matching, so host case, a default port or a trailing slash don't matter, but a different path, subdomain or non-default port does (e.g. `…/sse` vs `…/mcp` will not match).
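
A local approximation of that matching rule, useful as a pre-flight check. It is not the server's code: `same_server` is a hypothetical name, and it compares only host, port and path.

```python
from urllib.parse import urlsplit

DEFAULT_PORTS = {"http": 80, "https": 443}


def normalize(url):
    """Reduce a URL to the parts compared here."""
    parts = urlsplit(url)
    return (
        parts.hostname,                                 # lowercased by urlsplit
        parts.port or DEFAULT_PORTS.get(parts.scheme),  # default port == no port
        parts.path.rstrip("/"),                         # trailing slash ignored
    )


def same_server(credential_url, agent_url):  # hypothetical helper
    return normalize(credential_url) == normalize(agent_url)


print(same_server("https://MCP.linear.app:443/mcp/", "https://mcp.linear.app/mcp"))  # True
print(same_server("https://mcp.linear.app/sse", "https://mcp.linear.app/mcp"))       # False
```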

## 9. Scheduled deployment (when the use case is recurring)

Finish with a deployment only when the agent's job actually repeats on a clock: a weekly digest, a nightly sync, a market-hours poll. If the use case is on-demand or event-driven, skip this section and close with the launch script / webhook trigger instead.

```bash
curl -sS --fail-with-body "$BASE/deployments?beta=true" "${H[@]}" -d '{
  "name": "<human name>",
  "agent": "'$AGENT_ID'",
  "environment_id": "'$ENV_ID'",
  "initial_events": [ <the same kickoff event(s) as §4> ],
  "schedule": {"type": "cron", "expression": "0 7 * * 1", "timezone": "America/Los_Angeles"}
}'
ant beta:deployments create <<YAML ... YAML
```
**`initial_events` are replayed verbatim every run** — the kickoff text must use relative dates ("today", "the last N days as of this run"), never a literal date; re-read it for hard-coded dates before sending.
Response includes `schedule.upcoming_runs_at` — read it back to the founder to confirm.
Optional on the same body: `vault_ids`, memory/file/GitHub `resources`, `budget` (same shape as a session budget — see Cost & cleanup; applied to each run separately).
**Test now:** `curl -X POST -d '{}' "$BASE/deployments/$DEPLOYMENT_ID/run?beta=true" "${H[@]}"` (manual run, creates a session immediately; a curl with neither `-X POST` nor `-d` defaults to GET and 405s).
Run history: `GET $BASE/deployment_runs?deployment_id=...` (add `&has_error=true` to filter to runs that errored).
Pause / unpause / archive: `POST $BASE/deployments/$DEPLOYMENT_ID/{pause|unpause|archive}?beta=true`.
Cron = 5-field POSIX, minute granularity, IANA timezone, wall-clock time across DST changes. Limit: 1,000 deployments per org.
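
A heuristic sketch of the hard-coded-date check on `initial_events`. `literal_dates` is a hypothetical name, and the patterns cover only common English formats, so it supplements the re-read rather than replacing it.

```python
import re

MONTH = (r"jan(?:uary)?|feb(?:ruary)?|mar(?:ch)?|apr(?:il)?|may|june?|july?|aug(?:ust)?"
         r"|sep(?:t(?:ember)?)?|oct(?:ober)?|nov(?:ember)?|dec(?:ember)?")
DATE_RE = re.compile(
    r"\b\d{4}-\d{2}-\d{2}"                                  # 2026-06-14
    r"|\b\d{1,2}/\d{1,2}/\d{2,4}\b"                         # 6/14/2026
    rf"|\b(?:{MONTH})\.? \d{{1,2}}(?:st|nd|rd|th)?\b",      # June 14th
    re.IGNORECASE,
)


def strings(node):
    """Yield every string value nested in dicts and lists."""
    if isinstance(node, str):
        yield node
    elif isinstance(node, dict):
        for value in node.values():
            yield from strings(value)
    elif isinstance(node, list):
        for item in node:
            yield from strings(item)


def literal_dates(events):  # hypothetical helper
    """Return date-looking substrings found anywhere in the events."""
    return [hit for s in strings(events) for hit in DATE_RE.findall(s)]


events = [{"type": "user.define_outcome", "description": "Digest news since 2026-06-14",
           "rubric": {"type": "text", "content": "<rubric markdown>"}}]
print(literal_dates(events))  # ['2026-06-14']
```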

## Cost & cleanup

- Session `usage` (input/output/cache tokens, plus `list_cost` in whole cents and `active_seconds`) on `GET /sessions/:id` — read it after each run.
- Optional hard cap per session: add `"budget":{"type":"limit","max_list_cost":{"amount":"200","currency":"USD"}}` to the session-create body (`amount` = whole US cents as a string, so `"200"` = $2.00; a budget can only be added at creation). At the cap the session idles with `stop_reason: budget_reached`. Resume by raising the cap (`POST $BASE/sessions/$SESSION_ID` with a higher `max_list_cost`) or by removing it with `{"budget": null}` (one-way: it can't be added back). Priced at public list rates; spend can overshoot by the request in flight.
- Rate limits: creates 300/min, reads 1,200/min per org.
- End-of-session hygiene: archive sessions you're done with; never leave one `running`.
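
The cents-as-a-string `amount` is easy to get wrong by 100×. A minimal sketch of the conversion; `budget` is a hypothetical name.

```python
import json
from decimal import Decimal


def budget(dollars):  # hypothetical helper
    """Convert a dollar string such as "2.00" into the budget object."""
    cents = Decimal(dollars) * 100  # Decimal avoids float rounding
    if cents <= 0 or cents != cents.to_integral_value():
        raise ValueError("amount must be a positive whole number of cents")
    return {"type": "limit", "max_list_cost": {"amount": str(int(cents)), "currency": "USD"}}


# Merge into the create body.
print(json.dumps({"budget": budget("2.00")}))
```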

## Console links (paste these proactively whenever something is ready to review)

Deep links work — link the specific object that just became reviewable, not only the list page:

- Agent: `https://platform.claude.com/workspaces/<workspace>/agents/<AGENT_ID>` (confirmed in use)
- Deployments list (+ cron builder): `https://platform.claude.com/workspaces/<workspace>/deployments` (documented); a created deployment: `…/deployments/<DEPLOYMENT_ID>` (same pattern — confirm on first click)
- Session: `…/workspaces/<workspace>/sessions/<SESSION_ID>` (same pattern — confirm on first click; fall back to the sessions list if it 404s)

The `<workspace>` segment: use `default` until the real ID is known. It resolves when the key lives in the default workspace; otherwise add a one-time note: "switch workspaces with the picker (Settings → API Keys shows which workspace the key belongs to)". Once the founder pastes any Console URL, lift the workspace ID from it and use it in every later link.
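
A small sketch of lifting the workspace ID and building links from it, assuming pasted URLs follow the `/workspaces/<workspace>/` pattern; the function names and sample ids are hypothetical.

```python
import re


def workspace_from(url, fallback="default"):  # hypothetical helper
    """Return the workspace segment of a Console URL, or `fallback` if there is none."""
    match = re.search(r"platform\.claude\.com/workspaces/([^/?#\s]+)", url)
    return match.group(1) if match else fallback


def console_link(workspace, kind, object_id=None):  # hypothetical helper
    """kind is agents, deployments or sessions; omit object_id for the list page."""
    base = f"https://platform.claude.com/workspaces/{workspace}/{kind}"
    return f"{base}/{object_id}" if object_id else base


ws = workspace_from("https://platform.claude.com/workspaces/ws_demo/agents/agent_demo")
print(console_link(ws, "sessions", "sess_demo"))
# https://platform.claude.com/workspaces/ws_demo/sessions/sess_demo
```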

## Troubleshooting quick hits

- **401/403** → key not in `.env` / typo'd / billing issue. Fix `.env`, re-`source`, retry once.
- **400 on agent create ("tools")** → built-in tools were listed individually. Use the toolset wrapper: `"tools": [{"type": "agent_toolset_20260401"}]` (with `configs` overrides if needed) — never `{"type":"bash"}` etc.
- **404 on a path** → check the live docs for the exact resource path before assuming the feature doesn't exist (e.g. deployments live at `/v1/deployments`, docs page is `scheduled-deployments`).
- **405 on deployment manual run** → the curl defaulted to GET; use an explicit `-X POST` with a `{}` body.
- **jq: "control characters … not allowed"** → the response embeds the agent `system` prompt with literal newlines. Parse with `python3` + `json.JSONDecoder(strict=False)` instead of jq.
- **Stream looks hung** → you forgot `-N`, or the run is just long (8–10 min is normal). Poll `.status` instead.
- **`requires_action`** → the agent is waiting on YOU: a tool confirmation or a custom tool result. Read the last events and answer.
- **"I can't see it in the Console"** → the Console only shows the currently selected workspace; the objects live in the workspace the API key belongs to. Settings → API Keys → find the key → switch to that workspace → Managed Agents.
- **Vault MCP auth fails** → credential `mcp_server_url` doesn't point at the same server as the agent's `mcp_servers[].url` (different path, subdomain or non-default port; case and trailing slash are ignored).
- **Update rejected (version conflict)** → re-fetch the agent, retry with the current `version`.
