<!-- Copyright 2026 Anthropic PBC -->
<!-- SPDX-License-Identifier: Apache-2.0 -->

# Inspiration & example bank — Claude Managed Agents

> Reference points for the skill: official cookbooks to lift config patterns from, real production deployments to anchor "what good looks like," and officially grounded archetypes to offer as opening examples in the interview.
> **Sourcing rule:** everything in §1–§3 traces to an official Anthropic source (cookbook, docs, or Claude/Anthropic blog). Our own unvalidated ideas live in §5 (backlog).
> Collected 2026-06-14. If a live source disagrees with this file, the live source wins.

## How the skill uses this bank

- **In the opening (and any time during Q1):** offer the 2–3 closest archetypes (§3) as concrete examples of what an agent can be; if the founder wants a menu, present the closest few with AskUserQuestion.
- **When emitting the build kit:** if the founder's problem resembles a cookbook (§1), lift its config shape (tools, resources, event flow) rather than inventing one, and put the cookbook link in NEXT-DIRECTIONS.md as their "go deeper" reading.
- **When a founder asks "is anyone actually doing this?":** answer with the production stories (§2).

---

## 1. Official Anthropic cookbooks (the canonical examples)

Repo: [anthropics/claude-cookbooks → managed_agents/](https://github.com/anthropics/claude-cookbooks/tree/main/managed_agents) · rendered on [platform.claude.com/cookbook](https://platform.claude.com/cookbook/managed-agents-cma-iterate-fix-failing-tests). The cookbooks are Python notebooks; the folder also includes `utilities.py` (helpers such as `stream_until_end_turn`), example data, and integration subfolders (`slack/`, `sentry/`, `linear/`, `cma-mcp/`, `self_hosted_sandboxes/`).

### Applied cookbooks (closest to "a founder's real agent")

| Cookbook | What it builds | Primitives it demonstrates | Good reference for |
|---|---|---|---|
| [data_analyst_agent](https://platform.claude.com/cookbook/managed-agents-data-analyst-agent) | CSV in → narrative HTML report with charts (pandas/plotly) | Environment `packages`, file mounting, streaming, artifact retrieval | Any "analyze my data and report" agent |
| slack_data_bot | The analyst wrapped in a Slack bot: @mention it with a CSV, and replies continue the same session | Sessions as conversations, the founder's app as the interface, resuming sessions | Founders productizing an agent inside a chat surface |
| [sre_incident_responder](https://platform.claude.com/cookbook/managed-agents-sre-incident-responder) | Pager alert → investigate → open PR → pause for human approval → merge | Event-triggered sessions (webhook), custom tools, human-in-the-loop gating, Skills | Ops/on-call agents; any "act, then wait for approval" flow |
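
The "act, then wait for approval" flow from sre_incident_responder can be sketched as a small state machine. This is a minimal local sketch, not the cookbook's code: `Incident`, `handle_alert`, `resolve`, the state names, and the sample alert are all hypothetical, and `draft_fix` stands in for the agent's investigate-and-open-PR work.

```python
from dataclasses import dataclass
from typing import Callable, Optional


@dataclass
class Incident:
    """Hypothetical record of one alert-triggered run."""
    alert: str
    state: str = "new"
    pr: Optional[str] = None


def handle_alert(alert: str, draft_fix: Callable[[str], str]) -> Incident:
    """Draft a fix, then stop: this function never merges."""
    incident = Incident(alert)
    incident.pr = draft_fix(alert)  # stand-in for investigate + open PR
    incident.state = "awaiting_approval"
    return incident


def resolve(incident: Incident, approved: bool) -> Incident:
    """Apply the human decision; only a paused incident can be resolved."""
    if incident.state != "awaiting_approval":
        raise ValueError(f"cannot resolve from state {incident.state!r}")
    incident.state = "merged" if approved else "rejected"
    return incident


incident = handle_alert("checkout 500s", lambda alert: f"fix: {alert}")
paused_state = incident.state
resolve(incident, approved=True)
print(paused_state, "->", incident.state)  # awaiting_approval -> merged
```

Splitting the flow into two functions keeps the irreversible step (the merge) unreachable until a human decision arrives.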

### Guided tutorials (one primitive each, end-to-end)

| Tutorial | Teaches |
|---|---|
| [CMA_iterate_fix_failing_tests](https://platform.claude.com/cookbook/managed-agents-cma-iterate-fix-failing-tests) | **The entry point.** Agent/environment/session, file mounts, streaming event loop — via a do→observe→fix loop on a failing test suite |
| CMA_orchestrate_issue_to_pr | Multi-turn steering: issue → fix → PR → CI → review → merge, with mid-chain recovery |
| CMA_explore_unfamiliar_codebase | Grounding in a codebase; adding resources to a *running* session (`sessions.resources.add`) |
| CMA_gate_human_in_the_loop | Human-in-the-loop **expense approval** via custom tools (`decide()` / `escalate()`); handling `requires_action`, where the session goes idle until the caller responds |
| [CMA_prompt_versioning_and_rollback](https://platform.claude.com/cookbook/managed-agents-cma-prompt-versioning-and-rollback) | Agent versioning, regression detection, version pinning + rollback |
| [CMA_operate_in_production](https://platform.claude.com/cookbook/managed-agents-cma-operate-in-production) | MCP toolsets, vaults for per-end-user credentials, webhooks, resource lifecycle |
| [CMA_remember_user_preferences](https://platform.claude.com/cookbook/managed-agents-cma-remember-user-preferences) | Memory stores across sessions — customer preference learning and recall |
| [CMA_coordinate_specialist_team](https://platform.claude.com/cookbook/managed-agents-cma-coordinate-specialist-team) | Multiagent coordinator + three scoped specialists |
| [CMA_verify_with_outcome_grader](https://platform.claude.com/cookbook/managed-agents-cma-verify-with-outcome-grader) | Outcomes: the grade-and-revise loop (our default kickoff pattern) |
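
Since grade-and-revise is our default kickoff pattern, here is a minimal sketch of its control flow. It is a local stand-in, not the Outcomes API: the rubric is assumed to be a dict of plain predicates, and `grade_and_revise`, `revise`, `max_rounds`, and the criteria names are hypothetical.

```python
from typing import Callable, Dict, List, Tuple

Rubric = Dict[str, Callable[[str], bool]]  # assumption: criterion name -> check


def grade(draft: str, rubric: Rubric) -> List[str]:
    """Return the names of the criteria the draft fails."""
    return [name for name, check in rubric.items() if not check(draft)]


def grade_and_revise(
    draft: str,
    rubric: Rubric,
    revise: Callable[[str, List[str]], str],
    max_rounds: int = 3,
) -> Tuple[str, List[str]]:
    """Revise until every criterion passes or the round budget runs out."""
    failed = grade(draft, rubric)
    for _ in range(max_rounds):
        if not failed:
            break
        draft = revise(draft, failed)  # the grader's feedback drives the revision
        failed = grade(draft, rubric)
    return draft, failed


# Hypothetical rubric, plus a toy reviser that fixes one criterion per round.
rubric = {
    "summary": lambda d: "Summary:" in d,
    "source": lambda d: "Source:" in d,
}
FIXES = {"summary": "\nSummary: ...", "source": "\nSource: ..."}

final, remaining = grade_and_revise(
    "Draft report.", rubric, lambda d, failed: d + FIXES[failed[0]]
)
print(remaining)  # []
```

The round budget matters: without it, a criterion the agent cannot satisfy would loop forever.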

**Mapping to our interview:**

- Q2/Q2b ↔ verify_with_outcome_grader
- Q3 credentials ↔ operate_in_production
- Q5 event-driven ↔ sre_incident_responder
- Q7 memory ↔ remember_user_preferences
- Q8 multiagent ↔ coordinate_specialist_team
- Iteration/eval regression ↔ prompt_versioning_and_rollback

### Worked examples inside the docs themselves

- **Financial analyst building a DCF model in .xlsx:** the running example of the [Outcomes page](https://platform.claude.com/docs/en/managed-agents/define-outcomes) (rubric-graded spreadsheet deliverable) and the [Skills page](https://platform.claude.com/docs/en/managed-agents/skills) (`xlsx` skill).
- **Weekly compliance scan:** the running example of the [Scheduled deployments page](https://platform.claude.com/docs/en/managed-agents/scheduled-deployments) (cron `0 20 * * 5`, i.e. Fridays at 20:00, America/New_York); the launch post also names **nightly data sync** and **daily digest** as intended uses.
- **Coding assistant:** the quickstart's default agent (write code, run it, verify the output file).
- **Per-end-user agents with vaults:** the "Alice's Slack digest" pattern on the [Vaults page](https://platform.claude.com/docs/en/managed-agents/vaults), with one vault per end user and `external_user_id` in the metadata.
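
To sanity-check a weekly schedule like the compliance scan's `0 20 * * 5`, a minimal sketch can compute the next run. It assumes standard five-field cron (minute, hour, day of month, month, day of week, with 0 or 7 as Sunday) and handles only the fixed weekly case. `next_weekly_run` is a hypothetical helper, not the platform's scheduler.

```python
from datetime import datetime, timedelta


def next_weekly_run(expr: str, now: datetime) -> datetime:
    """Hypothetical helper: next run strictly after `now` for 'M H * * D'."""
    minute, hour, day, month, weekday = expr.split()
    if day != "*" or month != "*":
        raise ValueError("only weekly schedules are handled here")
    # Cron counts from Sunday = 0 (or 7); datetime.weekday() from Monday = 0.
    target = (int(weekday) - 1) % 7
    run = now.replace(hour=int(hour), minute=int(minute), second=0, microsecond=0)
    run += timedelta(days=(target - now.weekday()) % 7)
    if run <= now:  # this week's slot has already passed
        run += timedelta(days=7)
    return run


# Naive datetimes are read as wall-clock time in the schedule's zone.
next_run = next_weekly_run("0 20 * * 5", datetime(2026, 6, 14, 9, 0))
print(next_run)  # 2026-06-19 20:00:00
```

The result is wall-clock time in the schedule's zone (America/New_York in the docs example), so its UTC equivalent shifts by an hour across daylight-saving changes.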

---

## 2. Real production deployments (proof points)

When asked "is anyone actually doing this?", point to the customer stories in [the evolution of agentic surfaces](https://claude.com/blog/building-with-claude-managed-agents) and [Claude Managed Agents: get to production 10x faster](https://claude.com/blog/claude-managed-agents). The common thread (and the pitch to founders): the agent operates **inside the systems they already use** (codebase, wiki, ticketing, chat), and the managed harness means they don't have to build the agent infrastructure themselves.

Also worth reading: [Scaling Managed Agents: decoupling the brain from the hands](https://www.anthropic.com/engineering/managed-agents) (Anthropic engineering). It tells the architecture story (brain = model + harness, hands = sandbox, session = the persistent event log), which is useful framing for explaining Claude Managed Agents (CMA) to a founder in one breath.
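
A toy sketch of the brain / hands / session split, assuming the brain keeps no state outside the event log. The functions, event shapes, and `PLAN` are hypothetical and do not mirror the real API; the point is that the session alone is enough to resume work.

```python
import json
from typing import Dict, List, Optional

Event = Dict[str, str]    # hypothetical event shape
PLAN = ["ls", "pytest"]   # stand-in for what the model would decide


def brain(session: List[Event]) -> Optional[str]:
    """Pick the next command purely from the event log."""
    done = sum(event["type"] == "result" for event in session)
    return PLAN[done] if done < len(PLAN) else None


def hands(command: str) -> str:
    """Stand-in for the sandbox; it only echoes the command."""
    return f"ran {command}"


def run(session: List[Event], max_steps: int) -> List[Event]:
    """Harness loop: decide, execute, and append both events to the log."""
    for _ in range(max_steps):
        command = brain(session)
        if command is None:
            break
        session.append({"type": "action", "body": command})
        session.append({"type": "result", "body": hands(command)})
    return session


saved = json.dumps(run([], max_steps=1))        # stop early and persist the log
resumed = run(json.loads(saved), max_steps=10)  # resume from the log alone
results = [e["body"] for e in resumed if e["type"] == "result"]
print(results)  # ['ran ls', 'ran pytest']
```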

---

## 3. Archetypes to offer (every one traces to an official source)

| # | Archetype | v0 (today) | Source | Natural next directions |
|---|---|---|---|---|
| 1 | **Data analyst** | Hand it a CSV/export → narrative HTML report with charts: what's interesting, what changed. | data_analyst_agent cookbook | Weekly scheduled deployment against a fresh export; lives in Slack via the slack_data_bot pattern; their app embeds the report |
| 2 | **Ops responder with approval** | An alert/event → investigate → draft the fix or PR → stop and wait for human approval. | sre_incident_responder cookbook | Wire to their alerting webhook; custom tools into their backend; `always_ask` gates |
| 3 | **Document-producing analyst** | A research/finance task whose deliverable is a graded artifact — e.g. a DCF model in .xlsx judged against a rubric. | Outcomes + Skills docs (DCF example) | File-based rubrics; pptx/docx variants; recurring refresh on a deployment |
| 4 | **Engineering agent: issue → PR** | Take an issue, fix it, open the PR, recover when CI or review pushes back. | CMA_orchestrate_issue_to_pr + CMA_iterate_fix_failing_tests cookbooks | GitHub MCP + vault; triggered from their tracker; grounding pass on an unfamiliar repo first (CMA_explore_unfamiliar_codebase) |
| 5 | **Assistant that remembers your users** | A customer-facing helper whose memory store accumulates each user's preferences across sessions. | CMA_remember_user_preferences cookbook | One memory store + one vault per end user; Dreams to consolidate stored memories |
| 6 | **Recurring compliance / digest scan** | A scheduled sweep (weekly compliance scan, nightly data sync, daily digest) that runs and files its report unattended. | Scheduled-deployments docs + launch blog | Limited-networking allowlist; webhook notifications; outcome grading per run |
| 7 | **Specialist team** | A coordinator that delegates to a small roster of scoped specialists (research / review / write) working in parallel. | CMA_coordinate_specialist_team cookbook | Per-specialist models and tools; escalation tier on Opus |
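
Archetype 5's "one memory store + one vault per end user" amounts to a get-or-create lookup keyed on the user. A minimal in-memory sketch, assuming `external_user_id` is the key; `Provisioner` and the dict layout are hypothetical stand-ins for the real creation calls.

```python
from itertools import count
from typing import Dict


class Provisioner:
    """Hypothetical registry: one vault and one memory store per end user."""

    def __init__(self) -> None:
        self._ids = count(1)
        self._by_user: Dict[str, dict] = {}

    def resources_for(self, external_user_id: str) -> dict:
        """Create the pair on first sight; reuse it on every later session."""
        if external_user_id not in self._by_user:
            n = next(self._ids)  # stand-in for IDs the platform would return
            self._by_user[external_user_id] = {
                "vault_id": f"vlt_{n}",
                "memory_store_id": f"memstore_{n}",
                "metadata": {"external_user_id": external_user_id},
            }
        return self._by_user[external_user_id]


provisioner = Provisioner()
alice = provisioner.resources_for("alice")
bob = provisioner.resources_for("bob")
print(alice["vault_id"], bob["vault_id"])  # vlt_1 vlt_2
```

Reusing the pair gives a user continuity across sessions, while separate pairs keep one user's credentials and preferences away from another's.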

**Personalization rule:** change only the name/company/product slots, one sentence of domain context, and the output format. The underlying config shape comes unchanged from the source cookbook or doc.
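
One way to enforce the rule is to allow-list the slots and copy everything else through. This is a minimal sketch: the slot names, the `BASE` config keys, the prompt text, and the sample values are all hypothetical, not a real agent schema.

```python
from copy import deepcopy
from string import Template

# The only fields a founder's details may touch (names are assumptions).
SLOTS = {"name", "company", "product", "domain_context", "output_format"}

# Hypothetical config shape, standing in for one lifted from a cookbook.
BASE = {
    "system": "You are $name, an analyst for $company ($product). "
              "$domain_context Deliver $output_format.",
    "tools": ["read_file", "run_code"],
}


def personalize(base: dict, slots: dict) -> dict:
    """Fill the prompt slots; leave the rest of the config untouched."""
    if set(slots) != SLOTS:
        raise ValueError(f"expected exactly these slots: {sorted(SLOTS)}")
    config = deepcopy(base)
    config["system"] = Template(base["system"]).substitute(slots)
    return config


config = personalize(BASE, {
    "name": "Ada",
    "company": "Acme",
    "product": "Acme Billing",
    "domain_context": "Customers are small clinics.",
    "output_format": "an HTML report",
})
print(config["system"])
```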

---

## 4. Other references

- [Quickstart](https://platform.claude.com/docs/en/managed-agents/quickstart): the minimal four-call launch; also points to `/claude-api managed-agents-onboard` inside Claude Code.
- [What's new in Claude Managed Agents](https://claude.com/blog/whats-new-in-claude-managed-agents): announcement of scheduled deployments and env-var vault credentials (June 2026).
- [anthropics/skills → claude-api/shared/managed-agents-overview.md](https://github.com/anthropics/skills/blob/main/skills/claude-api/shared/managed-agents-overview.md): how Anthropic's own skills summarize CMA (a reference for the tone and level of detail of our SKILL.md).
- Community walk-throughs exist (Substack/blog tutorials, a third-party onboarding repo): fine as background, but always defer to the official docs/cookbooks for API shapes.

---

## 5. Other ideas backlog

These ideas are not yet validated against an official example, so don't offer them in the interview menu.

- Inbox triage (bucket emails, draft replies, never send)
- Competitive / market watch (weekly cited digest of competitor changes)
- Support-ticket / review summarizer (cluster by root cause, top-3 fixes)
- Research-to-brief (one question → decision-ready brief with sources)
- Investor update drafter (monthly metrics + notes → update draft)
