<!-- Copyright 2026 Anthropic PBC -->
<!-- SPDX-License-Identifier: Apache-2.0 -->

# Founder interview → Claude Managed Agent config

> How the skill turns a short, iterative interview with a technical founder into a concrete, launchable CMA configuration.
> Companion to `cma-primitives.md` (the inventory of what we can configure).

## The shape of the thing

The interview is not a form — it's a **mapping exercise**. Every answer locks in one or more primitive decisions. The output is a **build sheet** (`build-sheet.json` + human-readable files) that fully determines:

| Decision | Primitive(s) |
|---|---|
| Who the agent is, what it does, what it must never do | Agent: `name`, `system`, `model` |
| What "done" looks like | Outcome: `description`, rubric, `max_iterations` |
| What it needs to read/know | Tools (web), Files, GitHub resource, MCP servers + Vault creds, Memory store |
| What it produces and where | Skills (xlsx/docx/pptx/pdf), output conventions, custom tools |
| When it runs | Session (on-demand) vs Scheduled deployment (cron) vs their-app-triggered |
| What software the task needs | Environment: `packages`, runtime |
| What it's allowed to touch | Permission policies, networking allowlist, `read_only` memory |
| One worker or several | Single agent vs multiagent coordinator + roster |
| Whether it gets smarter | Memory store(s) + (later) Dreams |
| Who interacts with it, and how | Their interface: terminal / internal dashboard / their product (→ vault-per-user pattern) |

**Start from the defaults, build what the job needs.** The interview's job is to find what the founder's v0 actually requires beyond the starting point — not to ask about every primitive, and not to gatekeep the ones the job genuinely needs.

## How CMA's architecture maps onto our constructs

Anthropic's own framing of the architecture (from the engineering blog) is **brain / hands / session**: the *brain* is the model + harness (system prompt, decision logic, tool routing), the *hands* are the sandboxed execution environment, and the *session* is the persistent event log of everything that happened. Our constructs map onto those three one-to-one, plus one addition:

- **Brain** ↔ what the interview's Q1/Q4/Q6/Q8 produce → `agent.json` → the **Agent**, **Tools**, **Skills** cards.
- **Hands** ↔ Q3 (packages) + Q6 (networking) → `environment.json` → the **Environment** card.
- **Session** ↔ each run; Q5 decides who starts it (the founder, a cron, or their app) → `LAUNCH.md` / `deployment.json` → the **Deployment** card + the header's Planned/Launched status.
- The thing CMA adds beyond brain/hands/session — the **Outcome grader** — is what our Q2/Q2b feed, and it's why the build kit treats `outcome.md` + `evals/` as first-class files rather than prompt text.

### Primitive-by-primitive map

| CMA primitive | Decided by | Lands in the build kit as | Card on agent-overview.html | API call at launch | Official example to lift from |
|---|---|---|---|---|---|
| **Agent** (name, model, system) | Q1 job, Q6 behavioral never-dos, Q8 model/budget | `agent.json` / `agent.yaml` | Agent | `POST /v1/agents` (versioned; updates = new version) | Quickstart "Coding Assistant" |
| **Tools + permission policies** | Q3 inputs, Q4 outputs, Q6 approvals | `tools[]` in agent.json | Tools | part of agent create | Tools + Permission-policies docs |
| **Skills** (xlsx/docx/pptx/pdf, custom) | Q4 outputs | `skills[]` in agent.json | Skills | part of agent create | Skills docs "Financial Analyst" |
| **MCP servers + Vaults** | Q3 inputs behind logins, Q8 per-user pattern | `mcp_servers[]` + vault setup in LAUNCH.md | Connectors & vaults | `POST /v1/vaults` + `/credentials`; `vault_ids` at session/deployment | CMA_operate_in_production; Vaults docs "Alice" |
| **Custom tools** | Q4 "trigger something in *their* product" | `tools[]` (`type: custom`) + a note in their interface plan | Tools | part of agent create; results via `user.custom_tool_result` | CMA_gate_human_in_the_loop |
| **Multiagent** (coordinator + roster) | Q8 shape | `multiagent` in agent.json (only when earned) | Agent (roster note) | part of agent create | CMA_coordinate_specialist_team |
| **Environment** (packages, networking) | Q3 heavy inputs, Q6 hardening | `environment.json` | Environment | `POST /v1/environments` | Environments docs "data-analysis" |
| **Session** | Q5 = on-demand; also every eval run | `LAUNCH.md`, IDs in `IDS.env` | header status | `POST /v1/sessions` | Quickstart |
| **Events** (kickoff, steering, interrupts, confirmations) | Q2 (kickoff content), Q6 (confirmations) | `kickoff.json`, watch section of LAUNCH.md | — (live view stays in Console) | `POST /sessions/:id/events`, SSE stream | Events-and-streaming docs |
| **Outcome** (rubric + grader + iteration bound) | Q2 done, Q2b evidence | `outcome.md`, `first_prompt.txt`, `kickoff.json` | Outcome | `user.define_outcome` event | CMA_verify_with_outcome_grader; DCF example |
| **Files API** | Q2b eval cases, Q3 on-hand inputs, Q4 output retrieval | `evals/` inputs, output-fetch lines in LAUNCH.md | Evals | `/v1/files` (upload, `?scope_id=` list, download) | Outcomes docs "Retrieve deliverables" |
| **Memory stores** | Q7 learning | memory section of build sheet; seed calls in LAUNCH.md | Memory store | `POST /v1/memory_stores` + session `resources[]` | CMA_remember_user_preferences |
| **Scheduled deployment** | Q5 = recurring | `deployment.json` | Deployment | `POST /v1/deployments` (+ manual `/run` test) | Scheduled-deployments docs "weekly compliance scan" |
| **Webhooks** | Q5 = event-driven, or unattended monitoring | NEXT-DIRECTIONS entry (their backend subscribes) | Next directions | — | CMA_operate_in_production |
| **Dreams** | Q7 when memory will grow messy | NEXT-DIRECTIONS entry | Next directions | — | Dreams docs |
| **Self-hosted sandbox** | Q6 compliance/residency | NEXT-DIRECTIONS entry | Next directions | — | Self-hosted-sandboxes docs |

Reading the table by column: **Decided by** is where in the interview the decision gets made, **Lands in the build kit as** is the founder's editable copy, **Card** is how it shows up on the overview page, and **API call at launch** is what Phase 2 of the skill actually executes. Anything that ends up on the page's Next directions card never becomes an API call today; that's the definition of "deferred."
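
A minimal sketch of that split, turning per-primitive decisions into launch calls and deferred entries. The calls are copied from the table; the dict keys, the `plan_launch` helper, and placing vault and memory-store creation before the session (since the session references them) are assumptions for illustration.

```python
# ASSUMPTION: primitive keys, LAUNCH_ORDER and plan_launch are hypothetical names.
# Tools, skills, custom tools and multiagent are absent from this list on purpose:
# they ride along with agent create and have no call of their own.
LAUNCH_ORDER = [
    ("environment", "POST /v1/environments"),
    ("agent", "POST /v1/agents"),
    ("vault", "POST /v1/vaults"),                # ASSUMPTION: created before the session
    ("memory_store", "POST /v1/memory_stores"),  # ASSUMPTION: created before the session
    ("session", "POST /v1/sessions"),
    ("outcome", "user.define_outcome event"),
    ("deployment", "POST /v1/deployments"),
]
# Rows whose build-kit entry is always NEXT-DIRECTIONS.
ALWAYS_DEFERRED = {"webhooks", "dreams", "self_hosted_sandbox"}


def plan_launch(decisions):
    """Map {primitive: version slot} to (ordered launch calls, deferred primitives)."""
    calls = [call for prim, call in LAUNCH_ORDER if decisions.get(prim) == "v0"]
    deferred = sorted(
        prim for prim, slot in decisions.items()
        if slot != "v0" or prim in ALWAYS_DEFERRED
    )
    return calls, deferred


print(plan_launch({"agent": "v0", "environment": "v0", "session": "v0", "vault": "v1"}))
```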

### The starting point (what every build begins from)

- **One agent**, newest Opus-class model, full `agent_toolset_20260401`, `always_allow`
- **One cloud environment**, `unrestricted` networking, no extra packages
- **Outcome kickoff** (`user.define_outcome`), text rubric, `max_iterations: 3`
- Outputs written to `/mnt/session/outputs/`, fetched via Files API
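
A rough sketch of those defaults as the three payloads the build kit starts from. The values come from the list above; the field nesting (`default_config`, `permission_policy`, `config`, the `rubric` object) and the `starting_point` helper are assumptions, so check them against the current API docs before sending anything.

```python
import json


def starting_point(name, model, system, task, rubric):
    """Hypothetical helper: return default (agent, environment, kickoff) payloads."""
    # ASSUMPTION: the nesting of every payload below; verify against the docs.
    agent = {
        "name": name,
        "model": model,  # newest Opus-class slug, picked at launch
        "system": system,
        "tools": [{
            "type": "agent_toolset_20260401",
            "default_config": {"permission_policy": {"type": "always_allow"}},
        }],
    }
    environment = {
        "name": f"{name}-env",
        # No packages key: the default environment installs nothing extra.
        "config": {"type": "cloud", "networking": {"type": "unrestricted"}},
    }
    kickoff = {
        "type": "user.define_outcome",
        "description": f"{task} Write outputs to /mnt/session/outputs/.",
        "rubric": {"type": "text", "content": rubric},
        "max_iterations": 3,
    }
    return agent, environment, kickoff


# Placeholder values only; "<model-slug>" stands in for the real model ID.
payloads = starting_point("demo-agent", "<model-slug>", "Draft only.", "Summarize the inputs.", "- Is a markdown file")
print(json.dumps(payloads, indent=2))
```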

From there, **build what the job needs — scoped into versions, not gatekept by primitive**. Any primitive (MCP connector, vault, memory store, custom tool, document/custom skill, schedule, even multiagent) belongs in v0 if the core job doesn't work without it and it's wireable now (e.g. the credential is on hand). Everything the job wants but doesn't need on the first pass is laid out explicitly as **v1, v2, …** in NEXT-DIRECTIONS — a numbered sequence of planned increments, each with its mechanism — so "not in v0" reads as "scheduled for v1", never "cut".

The standing recommendation (not a rule): v0 is **read/analyze/draft only** — write-actions into external systems (send/post/merge/delete/place orders) usually ship in a later version behind an `always_ask` gate, once the founder trusts the output. If the founder explicitly wants a write-action in v0, wire it gated (`always_ask`, or a sandbox/paper variant) rather than refusing — say what the recommendation is and why, then build what they choose.
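
One way to read those scoping rules as code. The `Want` record, the `version_plan` helper, and giving each deferred item its own version in the order raised are assumptions; in a real interview this stays a judgment call.

```python
from dataclasses import dataclass


@dataclass(frozen=True)
class Want:
    """Hypothetical record of one thing the founder asked for."""
    name: str
    core: bool                     # the core job fails without it
    wireable_now: bool             # e.g. the credential is on hand
    external_write: bool = False   # send/post/merge/delete/place orders
    founder_insists: bool = False  # explicitly wants the write-action in v0


def version_plan(wants):
    """Slot each want into v0 or a numbered later version; nothing is dropped."""
    plan = {"v0": []}
    for want in wants:
        # Write-actions default to a later version and always carry the gate.
        needed = want.founder_insists if want.external_write else want.core
        label = f"{want.name} [always_ask]" if want.external_write else want.name
        if needed and want.wireable_now:
            plan["v0"].append(label)
        else:
            # ASSUMPTION: one deferred item per version, in the order raised.
            plan[f"v{len(plan)}"] = [label]
    return plan


print(version_plan([
    Want("web research", core=True, wireable_now=True),
    Want("post to Slack", core=True, wireable_now=True, external_write=True),
]))
# {'v0': ['web research'], 'v1': ['post to Slack [always_ask]']}
```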

---

## The interview

Eight question clusters (Q1 to Q8, plus Q2b as a companion to Q2), run **iteratively**, never as a form. Open light: a couple of warm sentences, 2–3 archetype examples from the examples bank, then Q1, with no boundaries block and no process talk. After their first answer, let them keep explaining (one open follow-up) before any suggestions or option menus; a founder telling their story usually answers 2–4 clusters at once, so only ask what's still open. Whenever the answer space is enumerable (which task, sources, schedule time, scope options, connector now vs later), use AskUserQuestion with concrete options; keep open-ended questions to one per turn. Raise boundaries and caveats briefly, in context, when they matter. Each cluster below lists what to ask, what you're listening for, and the mapping rules.

### Q1. The job — "Tell me about yourself and what you'd like to build."

Open and unrestrictive — they can bring anything an agent can do: their own task, a piece of their product, a customer-facing worker, an experiment. Listening for: a job with (a) real judgment+tool work in it and (b) inputs they can actually provide. Whether it recurs only decides the cadence question later (Q5) — it is not a requirement, and "this is for my product / my users" is just as good a starting point as "this eats my week".

**Maps to:** agent `name`, the core of `system`, and the archetype (ops chore / research-analyst / product probe / customer-facing worker).

Rules:
- **Let them explain first.** One open follow-up ("what would it actually do? what does a great first version look like to you?") before any reshaping, boundaries, or AskUserQuestion menus — respond to their picture, don't pre-empt it.
- If the ask needs things agents truly can't do (live phone calls, sub-second real-time reaction) → say so honestly and reshape it to the nearest thing an agent can do. Keep hard limits separate from defaults, and don't undersell: building a UI on top of the agent is fine (that's the generated-interface extension), and gated write-actions (send/post/place orders behind `always_ask`, or paper/sandbox variants) are possible, even in v0 if they want them.
- If they describe a *pipeline* of many jobs → capture the whole pipeline, build **stage one** today; the rest goes into Next directions (and may justify multiagent later, see Q8).

### Q2. Done — "Show me what a good result looks like. Concretely. What would you check to know it's right?"

Ask this **after** the job is understood, under its own clearly-named step ("Outcome & evals") — never in the opening message.

Listening for: checkable, binary-ish criteria. Push past "a useful summary" to "a markdown file with the 5 most important items, each with a link and one line of why".

**Maps to:** the **Outcome** — `description` (the task) + rubric (markdown, per-criterion checks) + `max_iterations`.

Rules:
- 3–6 explicit criteria; each independently gradeable. Vague criteria → noisy grading.
- If they have a known-good past example → use it: derive the rubric from what makes that example good (the docs explicitly recommend this).
- `max_iterations`: default 3. Raise toward 5–10 only when the task is genuinely hard to nail and run cost is acceptable. (Max 20.)
- The rubric lives in the kickoff, **not** the system prompt — so sharpening it later is free (no agent version bump).
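
A small sketch that applies these rules when assembling `kickoff.json`, using the "5 most important items" example above. The bounds come from the rules; `build_outcome` and the shape of the `rubric` field are assumptions.

```python
def build_outcome(description, criteria, max_iterations=3):
    """Hypothetical helper: build a user.define_outcome event from rubric criteria."""
    if not 3 <= len(criteria) <= 6:
        raise ValueError("aim for 3 to 6 independently gradeable criteria")
    if not 1 <= max_iterations <= 20:
        raise ValueError("max_iterations must be between 1 and 20")
    # One markdown bullet per criterion so each can be graded on its own.
    rubric = "\n".join(f"- {criterion}" for criterion in criteria)
    return {
        "type": "user.define_outcome",
        "description": description,
        "rubric": {"type": "text", "content": rubric},  # ASSUMPTION: field shape
        "max_iterations": max_iterations,
    }


kickoff = build_outcome(
    "Summarize the most important items in the provided inputs.",
    [
        "The deliverable is a markdown file in /mnt/session/outputs/",
        "It lists exactly 5 items",
        "Every item has a link",
        "Every item has one line on why it matters",
    ],
)
print(kickoff["rubric"]["content"])
```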

### Q2b. Evidence — "Do you have real examples we can test against? Past cases where you know what the right answer was?"

Asked in the same "Outcome & evals" step as Q2, not upfront. Listening for: real historical inputs **with known-good outputs** — last month's actual emails and how they triaged them, a competitor report they wrote by hand, the spreadsheet a contractor produced, tickets they already answered. This is the founder's eval set, and most founders have one without realizing it.

**Maps to:** the test/eval harness for v0 and beyond.

| What they have | What we do with it |
|---|---|
| 2–5 real past cases with known-good results | **Golden set.** Use one as the v0 kickoff input; hold the rest back. After the rubric passes on case 1, run the held-back cases as additional sessions and compare against what they actually did. |
| One known-good artifact, no inputs | Derive the rubric *from* it (per the Outcomes docs guidance) and use it as the reference when grading run #1. |
| Real inputs but no "right answers" | The founder is the grader: run it, they mark each rubric criterion pass/fail by hand on run #1 — that judgment becomes sharper rubric criteria for run #2. |
| Nothing real on hand (stealth, no data yet) | Synthesize 2–3 plausible test inputs *with them* during the interview; flag in NEXT-DIRECTIONS that the first week of real usage is the eval. |
| Fresh-data recurring task (news, raises, monitoring) — golden answers age out by design | The rubric IS the eval. Today's first verified output gets saved as `evals/case-01/expected.md` at close — it's the regression baseline for the next agent version, not a permanent golden answer. |
| Sensitive real data | Use it only if they're comfortable with it being stored (no zero data retention, ZDR); otherwise have them hand-redact it or synthesize look-alikes. The structure matters more than the values. |

How evals actually run on CMA (no separate eval product needed):
- **The Outcome rubric IS the per-run eval** — the grader scores every session against it and the verdict (`satisfied` / `needs_revision` / …) plus explanation is recorded on the session (`outcome_evaluations[]`).
- **A golden-set pass = N sessions, same agent version, one per test case** (cheap to script: loop over cases, create session, kickoff with the case as input, collect verdicts + outputs). Pin the agent `version` so results are comparable.
- **Regression check after iteration:** after any agent update (v2, v3…), re-run the golden set against the new version and diff verdicts — catches "fixed one case, broke another".
- Session `usage` gives cost-per-case alongside quality.
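
A minimal sketch of the golden-set pass and the regression diff. The API work (create a session pinned to a version, kick off, read the final verdict from `outcome_evaluations[]`) sits behind an injected `run_case` callable; that callable, both helper names, and the canned verdicts are hypothetical.

```python
def run_golden_set(cases, agent_version, run_case):
    """One run per case, all on the same agent version -> {case: verdict}."""
    return {case: run_case(case, agent_version) for case in cases}


def diff_verdicts(old, new):
    """Report cases whose pass/fail status flipped between two versions."""
    fixed, broke = [], []
    for case in sorted(old.keys() & new.keys()):
        was_ok, is_ok = old[case] == "satisfied", new[case] == "satisfied"
        if is_ok and not was_ok:
            fixed.append(case)
        elif was_ok and not is_ok:
            broke.append(case)
    return {"fixed": fixed, "broke": broke}


# Sample final verdicts standing in for real sessions.
CANNED = {
    ("case-01", 1): "max_iterations_reached", ("case-02", 1): "satisfied",
    ("case-01", 2): "satisfied", ("case-02", 2): "max_iterations_reached",
}


def fake_run_case(case, version):
    """Stand-in for: create session, send kickoff, wait, return the verdict."""
    return CANNED[(case, version)]


cases = ["case-01", "case-02"]
before = run_golden_set(cases, 1, fake_run_case)
after = run_golden_set(cases, 2, fake_run_case)
print(diff_verdicts(before, after))
# {'fixed': ['case-01'], 'broke': ['case-02']}
```

Both versions pass one case out of two here, so a pass rate alone would hide the regression; the per-case diff surfaces it.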

Rules:
- Don't gate v0 on a big eval set — **one real case to build against + 2–4 held back** is plenty; more goes in Next directions.
- If they picked a scheduled deployment (Q5), the golden set re-run becomes the pre-flight check before changing the deployed agent version.
- Record in the build sheet: where the eval cases live, which session IDs were the eval runs, and the verdict per case.

### Q3. Inputs — "What does it need to read or know to do this well?"

Triage every input they name into one of these buckets (this is the heart of the config):

| Input type | Maps to |
|---|---|
| Content they have on hand (docs, samples, exports) | **Files** attached to the session/deployment, or pasted into the kickoff |
| Live public information (sites, competitors, news, docs) | `web_search` / `web_fetch` (already in the toolset) |
| Their code | **GitHub resource** on the session/deployment |
| A SaaS behind a login that has a remote MCP server (Slack, Linear, Notion, GitHub…) | `mcp_servers` entry + `mcp_toolset` + **Vault `mcp_oauth`/`static_bearer` credential** |
| Any API/CLI keyed by an API key (their own backend, Stripe, Airtable…) | **Vault `environment_variable` credential** (+ host allowlisting on the credential) |
| Internal-only services not reachable from the internet | **MCP tunnel** (research preview) — flag, don't promise |
| Knowledge that should accumulate across runs (preferences, past decisions, what worked) | **Memory store** (see Q7) |

Rules:
- **Credential test:** if the key/token isn't available *right now*, v0 does without it. Substitute public web or pasted samples, or **mock the connector** (outbox / custom-tool pattern + endpoint schemas in `mock-connectors.md`) so the agent's behavior is already shaped for the real thing; a later version swaps in the real connector, with its credential in a vault.
- Anything sensitive: remind them the sandbox + Anthropic store session data (no ZDR) — synthesized data is fine for v0.
- If an input requires heavy parsing libraries (PDFs, spreadsheets, specific SDKs) → **environment `packages`** (pip/npm/apt…).
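
The triage table plus the credential test can be sketched as a lookup. The bucket keys and the `triage` helper are hypothetical labels for the rows above, not build-sheet field names.

```python
# ASSUMPTION: bucket keys are illustrative labels for the table rows.
ROUTES = {
    "on_hand": "Files (or pasted into the kickoff)",
    "public_web": "web_search / web_fetch",
    "code": "GitHub resource",
    "mcp_saas": "mcp_servers + mcp_toolset + vault mcp_oauth/static_bearer",
    "api_key": "vault environment_variable credential",
    "internal_only": "MCP tunnel (research preview)",
    "accumulating": "memory store",
}
NEEDS_CREDENTIAL = {"mcp_saas", "api_key"}


def triage(bucket, credential_on_hand=False):
    """Return (what v0 uses, what goes to NEXT-DIRECTIONS or None)."""
    route = ROUTES[bucket]
    if bucket == "internal_only":
        # Flag it, don't promise it. ASSUMPTION: samples stand in for v0.
        return "pasted samples", route
    if bucket in NEEDS_CREDENTIAL and not credential_on_hand:
        # Credential test failed: substitute or mock now, wire it later.
        return "public web, pasted samples, or mocked connector", route
    return route, None


print(triage("mcp_saas"))
print(triage("mcp_saas", credential_on_hand=True))
```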

### Q4. Outputs — "What artifact comes out, and where does it need to land?"

| Output | Maps to |
|---|---|
| Markdown / text / JSON report | default — `/mnt/session/outputs/`, fetched via Files API |
| Spreadsheet, deck, doc, PDF | **Anthropic skill**: `xlsx`, `pptx`, `docx`, `pdf` |
| A draft inside another system (PR, ticket, email draft, CRM note) | MCP write tool — **gated `always_ask`** in v0, or draft-text-only output |
| Triggering something in *their* product/backend | **Custom tool** (they execute it; define `input_schema`; their app returns `user.custom_tool_result`) |
| Something a human must review before it goes anywhere | keep agent draft-only; the review step lives in their interface (Q6/Q8) |
| A repeatable house format or procedure (report template, triage checklist, brand voice) | **Custom skill** for the agent — author it now if small, otherwise NEXT-DIRECTIONS with the skill outline |
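
A sketch of the custom-tool row: the agent config declares the tool, and the founder's app executes it and answers with `user.custom_tool_result`. The `flag_account` tool is hypothetical, and the incoming event's fields (`id`, `name`, `input`) and the result's `custom_tool_use_id` / `content` shape are assumptions to verify against the docs.

```python
import json

# Hypothetical tool; this entry would go in tools[] in agent.json.
FLAG_ACCOUNT = {
    "type": "custom",
    "name": "flag_account",
    "description": "Flag an account for human review in the founder's product.",
    "input_schema": {
        "type": "object",
        "properties": {"account_id": {"type": "string"}, "reason": {"type": "string"}},
        "required": ["account_id", "reason"],
    },
}


def flag_account(account_id, reason):
    """Stand-in for the founder's backend; the agent never runs this itself."""
    return {"flagged": account_id, "reason": reason}


HANDLERS = {"flag_account": flag_account}


def answer_tool_call(event):
    """Run the requested handler and wrap its output as the reply event."""
    output = HANDLERS[event["name"]](**event["input"])  # ASSUMPTION: event fields
    return {
        "type": "user.custom_tool_result",
        "custom_tool_use_id": event["id"],  # ASSUMPTION: field name
        "content": [{"type": "text", "text": json.dumps(output)}],  # ASSUMPTION: shape
    }


reply = answer_tool_call({
    "id": "call-1", "name": "flag_account",
    "input": {"account_id": "acct-1", "reason": "duplicate signup"},
})
print(reply)
```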

Rules:
- v0 never *sends/posts/merges/deletes* in external systems. Drafting is the deliverable; the send button stays human (or `always_ask`-gated) until they trust it. **Say what the guardrail actually is** — "the agent drafts; sending is wired later through a connector with an ask-before-send gate" — not just "it can't email".
- When the founder names a delivery destination, name the connector route back: which MCP server, what credential it needs (vault), and whether it's wireable today or Next direction #1. Slack and email both take real setup (app creation, OAuth/webhook, token in a vault), so default to **mocking the connector in v0** and wiring it for real as v1; if the founder wants to do it now, go for it — pull the latest connector docs first.
- Can't wire it now but they want the behavior? **Mock it** (`mock-connectors.md`): the agent writes schema-true payloads to an outbox (or calls a stubbed custom tool), and the real connector becomes a one-step swap in v1.
- When delivery is the point of the agent, **the v0 deliverable is the message itself** — the exact Slack message / email / ticket text (or schema-true payload) as the output file, ready to paste or send by hand. The next version then only adds the sending; the content and format are already proven.
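
A minimal sketch of the outbox pattern: check the payload against the destination's required fields, then write it to disk instead of sending it. The required fields come from the endpoint schemas in `mock-connectors.md`; the file naming and `write_outbox` helper are hypothetical.

```python
import json
import tempfile
from pathlib import Path

# Required fields from the schemas in mock-connectors.md.
REQUIRED = {"slack": {"channel", "text"}, "email": {"to", "subject", "body_markdown"}}


def write_outbox(outbox, connector, payload):
    """Save a schema-checked payload as the next numbered file; nothing is sent."""
    missing = REQUIRED[connector] - payload.keys()
    if missing:
        raise ValueError(f"payload is missing {sorted(missing)}")
    outbox.mkdir(parents=True, exist_ok=True)
    number = len(list(outbox.glob(f"{connector}-*.json"))) + 1
    path = outbox / f"{connector}-{number:03d}.json"
    path.write_text(json.dumps(payload, indent=2), encoding="utf-8")
    return path


# A temp dir stands in for a folder under /mnt/session/outputs/.
demo_outbox = Path(tempfile.mkdtemp()) / "outbox"
draft = write_outbox(demo_outbox, "slack", {"channel": "#demo", "text": "Weekly digest draft"})
print(draft.name)  # slack-001.json
```

Because the file already holds the exact payload, v1 only has to replace the disk write with the gated send.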

### Q5. Cadence — "When should this run: when you ask, on a schedule, or when something happens?"

| Answer | Maps to |
|---|---|
| "When I ask" | Plain **sessions** (create + kickoff). Fine for v0 and for testing. |
| "Every Monday at 7" / "nightly" / "weekly" | **Scheduled deployment**: cron `expression` + IANA `timezone`, `initial_events` carrying the kickoff. Test instantly with the manual `run` endpoint before trusting the cron. |
| "When a customer signs up / when a PR opens / when an email arrives" | Event-driven: **their app calls the API** (create session or `deployments/run`) from their own webhook handler. CMA webhooks run in the other direction, notifying their app of session lifecycle events. |
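
A sketch of what the "every Monday at 7" answer might become in `deployment.json`. `expression`, `timezone`, and `initial_events` are named in the table, and the `schedule` object follows the Scheduled-deployments docs; the `deployment_payload` helper is hypothetical, and the name and agent/environment references are left out.

```python
import json


def deployment_payload(expression, timezone, kickoff, rubric_passed):
    """Hypothetical helper: build the schedule part of deployment.json."""
    if not rubric_passed:
        # Deployments come last, after an ad-hoc session has passed the rubric.
        raise RuntimeError("run ad-hoc sessions until one passes the rubric")
    if len(expression.split()) != 5:  # minute hour day month weekday
        raise ValueError("expected a five-field cron expression")
    return {
        "schedule": {"type": "cron", "expression": expression, "timezone": timezone},
        "initial_events": [kickoff],  # replayed unchanged on every run
    }


weekly = deployment_payload(
    "0 7 * * 1",         # 07:00 every Monday
    "America/New_York",  # example IANA timezone
    {
        "type": "user.define_outcome",
        "description": "Cover the last 7 days as of this run.",
        "rubric": {"type": "text", "content": "- Every item has a link and one line of why"},
    },
    rubric_passed=True,
)
print(json.dumps(weekly, indent=2))
```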

Rules:
- Even for scheduled work, run everything as ad-hoc sessions first; the deployment is created **last**, once a session has passed the rubric.
- Capture the cron line + timezone verbatim in the build sheet; warn about the 1–3am DST window (local times there can be skipped or repeated on clock-change days) only if they pick a time inside it.
- **Cadence vs lookback consistency check:** if the run frequency and the data window disagree (e.g. daily run, 14-day lookback → mostly repeated content every run), resolve it now with one question (shorter window, less frequent run, or a memory store that tracks what's already been reported) rather than deferring it silently.
- Anything reused on a schedule (kickoff text, system prompt) must use **relative dates** ("today", "the last N days as of this run"), never a literal date — the deployment replays the same `initial_events` every run.
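
The last three checks are mechanical enough to sketch. The helper names are hypothetical, the overlap figure assumes content arrives evenly over time, the DST check only understands a plain numeric hour in five-field cron, and the date check only catches ISO-style dates.

```python
import re


def repeated_fraction(interval_days, lookback_days):
    """Share of each run's window already covered by the previous run."""
    # ASSUMPTION: content is spread evenly across the window.
    return max(0.0, 1 - interval_days / lookback_days)


def in_dst_window(cron):
    """True if a plain numeric cron hour falls between 01:00 and 02:59."""
    hour = cron.split()[1]  # ASSUMPTION: five-field cron, hour is the second field
    return hour.isdigit() and 1 <= int(hour) < 3


def literal_dates(text):
    """Find YYYY-MM-DD dates that would go stale when initial_events replay."""
    return re.findall(r"\b\d{4}-\d{2}-\d{2}\b", text)


# Daily run with a 14-day lookback: 13 of the 14 days were already covered.
print(f"{repeated_fraction(1, 14):.0%}")          # 93%
print(in_dst_window("30 2 * * *"))                # True
print(literal_dates("news since 2026-01-05"))     # ['2026-01-05']
print(literal_dates("the last 7 days as of this run"))  # []
```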

### Q6. Boundaries — "What must it never do?"

Two things are handled quietly, as defaults — not a discussion:
- **Iteration bound** via the Outcome's `max_iterations` (default 3) — the built-in stop condition. Mention once that a run costs cents; no spend-limit step.
- Behavioral never-dos ("never contact anyone", "never present guesses as facts") → lines in `system`. Cheap, do them now.

Everything else a founder raises here is **hardening, not v0** — capture it in **Next directions** (see below) with the exact mechanism so they can apply it after the session:

| Concern raised | Next-direction entry (mechanism) |
|---|---|
| "Only touch these specific sites/APIs" | Two separate controls, usually both: `allowed_domains` (or `blocked_domains`) on the `web_search` / `web_fetch` entries of the toolset's `configs` for what the web tools can reach, and environment `networking: limited` + `allowed_hosts` (+ `allow_mcp_servers` / `allow_package_managers`) for what the sandbox itself (bash, curl, SDKs) can reach — environment networking does not govern the web tools |
| "Ask me before it runs commands / posts anywhere" | Permission policy `always_ask` on `bash` or the relevant `mcp_toolset` (MCP already defaults to ask) — needs an interface that surfaces confirmations |
| "Don't let it rewrite our reference docs" | Memory store attached `read_only` |
| Compliance / data residency | Self-hosted sandbox environment on their infra |
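
A sketch of the first row's two controls side by side, since setting only one leaves the other path open. The option names come from the table; the example hosts and the `network_hardening` helper are hypothetical.

```python
import json


def network_hardening(web_domains, sandbox_hosts, needs_mcp=False, needs_packages=False):
    """Hypothetical helper: return (toolset fragment, environment networking fragment)."""
    # Control 1, in agent.json: what web_search / web_fetch can reach.
    toolset = {
        "type": "agent_toolset_20260401",
        "configs": [
            {"type": tool, "name": tool, "allowed_domains": list(web_domains)}
            for tool in ("web_search", "web_fetch")
        ],
    }
    # Control 2, in environment.json: what bash, curl and SDKs can reach.
    networking = {
        "type": "limited",
        "allowed_hosts": list(sandbox_hosts),
        "allow_mcp_servers": needs_mcp,
        "allow_package_managers": needs_packages,
    }
    return toolset, networking


toolset, networking = network_hardening(["example.com"], ["api.example.com"])
print(json.dumps({"tools": [toolset], "networking": networking}, indent=2))
```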

### Q7. Learning — "Should run #10 be smarter than run #1? What should it remember?"

| Answer | Maps to |
|---|---|
| "No, each run is independent" | No memory store. Simpler. Done. |
| "It should remember my preferences / past decisions / what it already processed" | One **memory store**, `read_write`, attached to every session/deployment; seed it with 2–3 starter memories at launch |
| "There's reference material it should always consult but never change" | Second store, `read_only` (cheap insurance against prompt-injection poisoning) |
| "Per-customer memory" (their product) | One store **per end user/customer**, attached per session — pairs with vault-per-user (Q8) |
| "Memory will get messy over time" | Roadmap note: **Dreams** consolidation (research preview) |

Limits to respect silently: ≤8 stores/session, ≤10,000 memories/store, small focused files.
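
A minimal sketch of turning those answers into session `resources[]` entries while checking the store limit. The access modes and the limit come from above; the entry's field names, the store IDs, and the `memory_resources` helper are assumptions.

```python
MAX_STORES_PER_SESSION = 8


def memory_resources(writable_ids=(), reference_ids=()):
    """Hypothetical helper: build the memory entries for a session's resources[]."""
    pairs = [(store, "read_write") for store in writable_ids]
    # Reference material is attached read_only so injected text can't rewrite it.
    pairs += [(store, "read_only") for store in reference_ids]
    if len(pairs) > MAX_STORES_PER_SESSION:
        raise ValueError(f"at most {MAX_STORES_PER_SESSION} stores per session")
    return [
        # ASSUMPTION: field names; verify against the memory docs.
        {"type": "memory_store", "memory_store_id": store, "access": access}
        for store, access in pairs
    ]


print(memory_resources())  # independent runs attach nothing: []
print(memory_resources(["prefs-store"], ["reference-store"]))  # placeholder IDs
```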

### Q8. Shape & surface — "Who uses this — just you, your team, or your customers? And where do they interact with it?"

This determines two things: **multiagent or not**, and **what their interface is** (the founder's own product surface — see note at bottom).

Multiagent rules (default is NO):
- One job, one context → **single agent**. Always start here.
- Genuinely separable specializations (different tools/credentials/models per role), or fan-out over many independent items, or an escalation tier → **coordinator + roster** (`multiagent`), depth 1, ≤20 roster / ≤25 threads. Build the single most valuable subagent first; the coordinator comes after at least one subagent works alone.
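
Those rules read roughly as the sketch below; `choose_shape` and its parameters are hypothetical, and only the roster limit is checked (depth and thread limits are left to the config review).

```python
MAX_ROSTER = 20


def choose_shape(separable_roles=False, fan_out=False, escalation_tier=False,
                 working_subagents=0, roster_size=0):
    """Hypothetical helper: pick what to build today from the Q8 answers."""
    if not (separable_roles or fan_out or escalation_tier):
        return "single agent"  # the default
    if roster_size > MAX_ROSTER:
        raise ValueError(f"roster is capped at {MAX_ROSTER} agents")
    if working_subagents < 1:
        # Multiagent is justified, but no subagent has proven itself alone yet.
        return "most valuable subagent first"
    return "coordinator + roster"


print(choose_shape())                                   # single agent
print(choose_shape(fan_out=True, roster_size=3))        # most valuable subagent first
print(choose_shape(fan_out=True, roster_size=3, working_subagents=1))  # coordinator + roster
```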

Interface mapping:

| "Who/where" | What it implies |
|---|---|
| Just the founder, terminal is fine | The launch scripts + `ant`/curl ARE the interface; nothing more to build |
| Founder + small team, want visibility | Console (session list + session viewer) + the **agent-overview page** we generate. A **generated interface** (Claude Code builds it in a follow-up session — graphical output, results viewer over the Files/Sessions API, or a way to interact with the agent) is the standard tailored-extension offer here when it suits the need — v1, not v0. |
| Their customers, inside their product | Their app calls the CMA API: a session per user (or per job), **vault per end user** (`metadata.external_user_id`), webhooks for completion; their own UI streams events / shows outputs / surfaces `always_ask` confirmations |
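
A sketch of the vault-per-user row from the app's side: create a vault the first time a user shows up, then pass it to each of that user's sessions. The paths, `metadata.external_user_id`, and `vault_ids` come from this doc; the other field names, the injected `post` callable, and the in-memory cache are assumptions, and adding credentials to the vault is left out.

```python
from itertools import count


def start_user_session(post, vault_by_user, user_id, agent_id, env_id):
    """Hypothetical helper: reuse (or create) the user's vault, then open a session."""
    if user_id not in vault_by_user:
        vault = post("/v1/vaults", {
            "display_name": user_id,  # ASSUMPTION: field name
            "metadata": {"external_user_id": user_id},
        })
        vault_by_user[user_id] = vault["id"]  # a real app would persist this mapping
    return post("/v1/sessions", {
        "agent": agent_id,          # ASSUMPTION: field name
        "environment_id": env_id,   # ASSUMPTION: field name
        "vault_ids": [vault_by_user[user_id]],
    })


calls, _ids = [], count(1)


def fake_post(path, body):
    """Stand-in HTTP client: record the path and echo the body with a fake ID."""
    calls.append(path)
    return {"id": f"id-{next(_ids)}", **body}


vaults = {}
first = start_user_session(fake_post, vaults, "user-a", "agent-1", "env-1")
second = start_user_session(fake_post, vaults, "user-a", "agent-1", "env-1")
print(calls)  # ['/v1/vaults', '/v1/sessions', '/v1/sessions']
```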

Also captured here: model & budget posture — default newest Opus-class (quality first; runs still cost cents); drop to Sonnet-class only if they explicitly want cheaper/faster runs; `speed: fast` only if they ask about latency.

---

## Output of the interview: the build sheet

Everything above lands in `./my-agent/`:

| File | Contents |
|---|---|
| `build-sheet.json` | The full structured mapping (every primitive decision + rationale) — **this is what the primitives UI renders** |
| `agent.json` / `agent.yaml` | The agent config (name, model, system, tools+policies, mcp_servers, skills, multiagent if any) |
| `environment.json` | Env config (packages, networking) |
| `outcome.md` | The rubric |
| `kickoff.json` | The `user.define_outcome` (or `user.message`) event payload |
| `deployment.json` | Cron schedule + initial events (only if Q5 = scheduled) |
| `evals/` | The golden set: one folder per test case (`input.*` + `expected.md` or known-good artifact), plus `run-evals.sh` (loop: session per case, kickoff, collect `outcome_evaluations[]` verdicts + usage into `evals/results-<agent-version>.json`) |
| `agent-overview.html` + `overview.css` | The "spec sheet" page: a static view of every primitive in use (agent, rubric, tools, connections, memory, schedule, evals, next directions). **Claude Code writes it once and edits it in place**; it is not a script the founder runs. Copy `references/overview.css` alongside it, Write the HTML after the interview, then, after launch and each iteration, Edit only the slots that change (status pill, IDs, run-log rows, verdicts). Template/example: `references/overview-template.html`. Live observability stays in the Console. |
| `launch.sh` / `LAUNCH.md` | The exact create-calls in order, saving IDs to `IDS.env` |
| `NEXT-DIRECTIONS.md` | The version plan. **Whenever something doesn't belong in v0 — at any point in the session — it goes here, in the moment**, slotted into a numbered later version (v1, v2, …) with the exact mechanism + doc link: write-actions with approval gates, network allowlists, read-only memory, vault creds not in hand, multiagent stages, self-hosted sandboxes, Dreams, the founder's productized interface. It reads as a sequence of planned releases, not a list of cuts. |

`IDS.env` accumulates real IDs as objects are created (`AGENT_ID`, `AGENT_VERSION`, `ENV_ID`, `SESSION_ID`, `MEMSTORE_ID`, `VAULT_ID`, `DEPLOYMENT_ID`) — the bridge between "planned" and "live" that the UI uses.
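
One way `IDS.env` can also make the launch resumable, sketched under the assumption that the file holds plain `KEY=value` lines; `load_ids`, `ensure_id`, and the `create` callable are hypothetical stand-ins for what `launch.sh` does around each create-call.

```python
import tempfile
from pathlib import Path


def load_ids(path):
    """Parse KEY=value lines (ASSUMPTION: no quoting); missing file means no IDs yet."""
    if not path.exists():
        return {}
    lines = path.read_text(encoding="utf-8").splitlines()
    return dict(line.split("=", 1) for line in lines if "=" in line)


def ensure_id(path, key, create):
    """Return the saved ID for key, or call create() once and append the result."""
    ids = load_ids(path)
    if key in ids:
        return ids[key]  # already live: skip the create-call on a re-run
    value = create()
    with path.open("a", encoding="utf-8") as handle:
        handle.write(f"{key}={value}\n")
    return value


ids_file = Path(tempfile.mkdtemp()) / "IDS.env"
ensure_id(ids_file, "ENV_ID", lambda: "env-placeholder")
print(ensure_id(ids_file, "ENV_ID", lambda: "never-called"))  # env-placeholder
```

Appending right after each call means a launch that fails midway can be re-run without creating duplicate objects.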

## Sequencing (v0 first, upgrades after)

1. **Light open + interview** → warm welcome, 2–3 examples, the open question, then let them explain before steering. Run the iterative interview, raising boundaries only in context. Read the design back as the brief (primitives table · v1/v2 section · eval table) and get it approved via AskUserQuestion. **Generate and open agent-overview.html immediately on approval** (something to look at while the rest is built), then emit the build sheet + files. Collect eval cases (Q2b) into `evals/`: case 1 becomes the v0 input, the rest are held back.
2. **Stage** → validate payloads, write the resumable launch sequence and LAUNCH.md, `ant`/curl check — all without the key. The brief already told them what credentials to go grab and where (API key; any connector token/webhook), so by now they're fetching in parallel. Then the key step, made as easy as possible: check the shell env first (skip the ask if it's already set); otherwise pre-create `my-agent/.env` (chmod 600) and have the founder paste the key into it via its absolute path — never into the chat. Keep staging/explaining while they do. Model pick happens at launch (newest Opus-class; show the full slug from then on).
3. **Launch v0** → env → agent → session → outcome kickoff **on eval case 1**. Watch the stream; hand them the Console link for the key's workspace.
4. **While it runs** → Edit agent-overview.html in place (status pill → live, drop in IDs as Console links, append run-log row); draft NEXT-DIRECTIONS; seed memory store if planned.
5. **Grade & iterate** → read grader verdict + outputs against the rubric *and against the known-good answer for case 1* (grading table); pick the next move via AskUserQuestion; change ONE thing (rubric edit = free; system/tool change = new agent version); re-kickoff. Once a version passes, fire the held-back eval cases (`run-evals.sh`) against it as parallel background tasks while you keep talking.
6. **Make it theirs** → if scheduled: create the deployment (relative dates only in `initial_events`) + manual `run` test; eval results recorded per agent version; Next directions finalized (incl. "re-run evals before promoting any new agent version to the deployment"); then invoke `/wrap-up` — it owns the close: overview page reopened, primitives recap table, run log, 1–2 tailored extensions, hygiene sweep.
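
The key step in stage 2 can be sketched as below, assuming a POSIX filesystem and that the key lives in a variable named `ANTHROPIC_API_KEY`; `prepare_key_file` is a hypothetical helper.

```python
import os
import tempfile
from pathlib import Path

KEY_VAR = "ANTHROPIC_API_KEY"  # ASSUMPTION: variable name


def prepare_key_file(kit_dir, env):
    """Return None if the key is already set, else the absolute path of a 0600 .env."""
    if env.get(KEY_VAR):
        return None  # skip the ask
    path = (kit_dir / ".env").resolve()
    path.parent.mkdir(parents=True, exist_ok=True)
    if not path.exists():
        # Create with owner-only permissions up front, leaving the value blank.
        fd = os.open(path, os.O_WRONLY | os.O_CREAT | os.O_EXCL, 0o600)
        with os.fdopen(fd, "w", encoding="utf-8") as handle:
            handle.write(f"{KEY_VAR}=\n")
    path.chmod(0o600)  # also tightens a pre-existing file without overwriting it
    return path


# A temp dir stands in for ./my-agent/; pass os.environ in real use.
kit = Path(tempfile.mkdtemp()) / "my-agent"
print(prepare_key_file(kit, {}))  # the path to show the founder
```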

---

## Note on the founder's *own* interface (the FYI)

The thing built here is the **worker**. How the founder (or their users) talk to it afterwards is a separate, deliberate choice captured in Q8 and written into NEXT-DIRECTIONS:

- **Terminal-only** is legitimate and complete for a solo founder (scripts + `ant` + Console).
- **Internal surface**: the agent-overview page we generate doubles as a minimal spec/status view; a **generated interface** is offered as a tailored extension when it suits the need — graphical output, a results viewer over the Files/Sessions API, or a way to interact with the agent — built by Claude Code in a follow-up session.
- **Productized**: their app owns the UX — creating sessions/vaults per user, streaming events, rendering outputs, surfacing tool confirmations. That's their build, not ours; the build sheet gives them the API map for it.
