<!-- Copyright 2026 Anthropic PBC -->
<!-- SPDX-License-Identifier: Apache-2.0 -->

# Mock connectors — design now, wire later

Sometimes the founder wants a connector (Slack, email, an issue tracker, their own backend, a brokerage) that can't be wired in this session: the credential isn't on hand, OAuth would take too long, or they just want to keep moving. Don't drop the capability, and don't pretend it exists. **Mock it, visibly**, so v0 already behaves as if the connector were there and the later version is a swap, not a redesign.

## Two mock styles

**1. Outbox mock: the default; works unattended and on deployments.**
The agent writes each would-be action as a JSON file to `/mnt/session/outputs/outbox/<seq>-<action>.json`, using the same payload shape the real call would take (schemas below). Add one line to the system prompt: *"You cannot send/post X directly yet. For each action you would take, write the exact payload to the outbox instead."* Add a rubric criterion that every outbox payload is complete and matches its schema. The founder can read the outbox as a queue of "what it would have done."

Swap to real (v1): add the MCP server to `mcp_servers`, add a vault credential and an `always_ask` gate, then remove the outbox instruction. As long as the outbox schema matches the real tool's input schema, the payloads the agent already produces map 1:1 onto that tool's arguments.
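
A minimal sketch of the outbox file convention, useful for seeing what the agent should produce and how to read it back in order. The directory and the `<seq>-<action>.json` pattern come from the description above; the helper names, the three-digit zero padding, and the single-writer setup are assumptions.

```python
import json
import re
import tempfile
from pathlib import Path

OUTBOX = Path("/mnt/session/outputs/outbox")
NAME = re.compile(r"(\d+)-(.+)\.json")  # <seq>-<action>.json


def entries(outbox: Path = OUTBOX) -> list:
    """Hypothetical helper: (seq, action, path) tuples sorted by seq."""
    found = []
    for path in outbox.glob("*.json"):
        match = NAME.fullmatch(path.name)
        if match:  # skip files that don't follow the naming pattern
            found.append((int(match[1]), match[2], path))
    return sorted(found)


def write_outbox(action: str, payload: dict, outbox: Path = OUTBOX) -> Path:
    """Hypothetical helper: record one would-be action instead of sending it."""
    outbox.mkdir(parents=True, exist_ok=True)
    # Assumption: one writer at a time, so highest seq + 1 is free.
    seq = max((s for s, _, _ in entries(outbox)), default=0) + 1
    # Assumption: pad to three digits so directory listings sort naturally.
    path = outbox / f"{seq:03d}-{action}.json"
    # Mode "x" raises if the file exists, so nothing is overwritten.
    with path.open("x", encoding="utf-8") as f:
        json.dump(payload, f, indent=2, ensure_ascii=False)
    return path


if __name__ == "__main__":
    # Demo in a temp directory with a hypothetical channel and message.
    with tempfile.TemporaryDirectory() as tmp:
        box = Path(tmp)
        write_outbox("slack.post_message", {"channel": "#ops", "text": "Done."}, box)
        for seq, action, path in entries(box):
            print(seq, action, path.read_text(encoding="utf-8"))
```

The action name lives in the filename, so the file body holds only the payload and can be passed to the real tool without unwrapping.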

**2. Custom-tool mock: for when the founder wants to feel the interaction live.**
Define a `custom` tool on the agent with a realistic `input_schema` (schemas below). The agent's calls surface as `requires_action`; answer each one in-session with a stubbed `user.custom_tool_result` (e.g. `{"ok": true, "id": "mock_123"}`). This is good for shaping tool-call behaviour while the founder watches, but **not** suitable for unattended schedules, because every call blocks until something answers it.

Swap to real: replace the custom tool with the real `mcp_toolset` entry.
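
A rough sketch of the two pieces of a custom-tool mock: the tool definition and the stubbed answer. Only `custom`, `input_schema`, and `user.custom_tool_result` come from the description above. The other field names (`id`, `input`, `custom_tool_use_id`, `content`), the tool name, and the `stub_result` helper are assumptions; check them against the current API reference. Receiving and sending events is left out.

```python
import itertools
import json

# Hypothetical tool name; underscores in case dots are not accepted.
SLACK_TOOL = {
    "type": "custom",
    "name": "slack_post_message",
    "description": "MOCK: post a message to Slack. Nothing is actually sent.",
    "input_schema": {
        "type": "object",
        "required": ["channel", "text"],
        "properties": {
            "channel": {"type": "string", "description": "Channel name or ID"},
            "text": {"type": "string", "description": "Message body (markdown)"},
            "thread_ts": {"type": "string", "description": "Optional thread to reply in"},
        },
    },
}

_mock_ids = itertools.count(1)


def stub_result(call: dict, tool: dict = SLACK_TOOL) -> dict:
    """Hypothetical helper: build the stubbed answer to one pending call."""
    # Assumption: the call carries its arguments under "input".
    required = tool["input_schema"]["required"]
    missing = [key for key in required if key not in call["input"]]
    if missing:
        body = {"ok": False, "error": "missing: " + ", ".join(missing)}
    else:
        body = {"ok": True, "id": f"mock_{next(_mock_ids)}"}
    # Assumption: the envelope fields other than "type".
    return {
        "type": "user.custom_tool_result",
        "custom_tool_use_id": call["id"],
        "content": [{"type": "text", "text": json.dumps(body)}],
    }


if __name__ == "__main__":
    # Hypothetical pending call with the required "text" field left out.
    print(stub_result({"id": "call_1", "input": {"channel": "#ops"}}))
```

Returning an error for an incomplete call lets the founder watch how the agent recovers from a failure, not only the happy path.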

Either way, tell the founder which mock you used and why, and record the swap-to-real route in NEXT-DIRECTIONS (which MCP server, which vault credential type, which gate).

## Typical endpoint schemas

Use these as the outbox payload shape, the custom tool's `input_schema`, or both. They are trimmed to the fields that matter; extend them to match the founder's real system.

```jsonc
// slack.post_message
{"type":"object","required":["channel","text"],"properties":{
  "channel":{"type":"string","description":"Channel name or ID"},
  "text":{"type":"string","description":"Message body (markdown)"},
  "thread_ts":{"type":"string","description":"Optional thread to reply in"}}}

// email.create_draft / email.send
{"type":"object","required":["to","subject","body_markdown"],"properties":{
  "to":{"type":"array","items":{"type":"string"}},
  "cc":{"type":"array","items":{"type":"string"}},
  "subject":{"type":"string"},
  "body_markdown":{"type":"string"},
  "attachments":{"type":"array","items":{"type":"string"},"description":"Paths under /mnt/session/outputs/"}}}

// issue.create  (Linear / Jira / GitHub Issues)
{"type":"object","required":["title","description_markdown"],"properties":{
  "title":{"type":"string"},
  "description_markdown":{"type":"string"},
  "labels":{"type":"array","items":{"type":"string"}},
  "assignee":{"type":"string"},
  "priority":{"type":"string","enum":["urgent","high","medium","low"]}}}

// webhook.post  (the founder's own backend)
{"type":"object","required":["url","json_body"],"properties":{
  "url":{"type":"string"},
  "method":{"type":"string","enum":["POST","PUT","PATCH"],"default":"POST"},
  "headers":{"type":"object","additionalProperties":{"type":"string"}},
  "json_body":{"type":"object"}}}

// calendar.create_event
{"type":"object","required":["title","start_iso","end_iso"],"properties":{
  "title":{"type":"string"},
  "start_iso":{"type":"string","description":"ISO 8601 with timezone"},
  "end_iso":{"type":"string"},
  "attendees":{"type":"array","items":{"type":"string"}},
  "description":{"type":"string"}}}

// crm.create_note
{"type":"object","required":["entity","note_markdown"],"properties":{
  "entity":{"type":"string","description":"Company/contact name or CRM ID"},
  "note_markdown":{"type":"string"}}}

// broker.place_order  (mock / paper only — real execution is always a gated later version)
{"type":"object","required":["ticker","side","quantity","order_type"],"properties":{
  "ticker":{"type":"string"},
  "side":{"type":"string","enum":["buy","sell"]},
  "quantity":{"type":"number"},
  "order_type":{"type":"string","enum":["market","limit"]},
  "limit_price":{"type":"number"},
  "time_in_force":{"type":"string","enum":["day","gtc"],"default":"day"}}}
```
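
The "complete and matches the schema" criterion can also be spot-checked mechanically. This is a minimal sketch, assuming a hand-rolled checker is enough: it covers only the keywords these schemas use to constrain values (`type`, `required`, `properties`, `items`, `enum`, `additionalProperties`) and is not a full JSON Schema validator. The `check` and `check_order` helpers are hypothetical, and the rule that a limit order needs a `limit_price` is added on top because the schema does not enforce it.

```python
TYPES = {"object": dict, "array": list, "string": str, "number": (int, float)}

# broker.place_order, copied from the schema catalog without annotations.
PLACE_ORDER = {
    "type": "object",
    "required": ["ticker", "side", "quantity", "order_type"],
    "properties": {
        "ticker": {"type": "string"},
        "side": {"type": "string", "enum": ["buy", "sell"]},
        "quantity": {"type": "number"},
        "order_type": {"type": "string", "enum": ["market", "limit"]},
        "limit_price": {"type": "number"},
        "time_in_force": {"type": "string", "enum": ["day", "gtc"]},
    },
}


def check(value, schema: dict, where: str = "$") -> list:
    """Hypothetical helper: return a list of problems; empty means it passed."""
    expected = schema["type"]
    # bool is a subclass of int, so reject it before the "number" test.
    if isinstance(value, bool) or not isinstance(value, TYPES[expected]):
        return [f"{where}: expected {expected}"]
    errors = []
    if "enum" in schema and value not in schema["enum"]:
        errors.append(f"{where}: not one of {schema['enum']}")
    if expected == "array" and "items" in schema:
        for i, item in enumerate(value):
            errors += check(item, schema["items"], f"{where}[{i}]")
    if expected == "object":
        for key in schema.get("required", []):
            if key not in value:
                errors.append(f"{where}.{key}: missing")
        props = schema.get("properties", {})
        extra = schema.get("additionalProperties")
        for key, item in value.items():
            sub = props.get(key, extra)
            if isinstance(sub, dict):  # keys with no sub-schema are allowed
                errors += check(item, sub, f"{where}.{key}")
    return errors


def check_order(payload: dict) -> list:
    """Hypothetical helper: schema check plus one cross-field rule."""
    errors = check(payload, PLACE_ORDER)
    # Assumption: a limit order without a price counts as incomplete.
    if payload.get("order_type") == "limit" and "limit_price" not in payload:
        errors.append("$.limit_price: missing for limit order")
    return errors


if __name__ == "__main__":
    # Hypothetical paper order that omits the limit price.
    order = {"ticker": "ACME", "side": "buy", "quantity": 10, "order_type": "limit"}
    print(check_order(order))
```

Once the schemas grow to match the founder's real system, a full JSON Schema validator is likely the safer choice.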
