---
name: wrap-up
description: Close out (or revisit) a Claude Managed Agent build — refresh the overview page, recap every primitive the founder now owns, show the run log and live status, suggest 1–2 tailored next upgrades, and sweep hygiene (sessions archived, key only in .env, no literal dates in deployment kickoffs). Use when the founder says "/wrap-up", "wrap up", "close it out", "where do things stand with my agent", or at the end of a /launch-your-agent build.
version: 0.2.0
dependencies: A `./my-agent/` folder from /launch-your-agent. ANTHROPIC_API_KEY in `my-agent/.env` is optional; without it the wrap-up is describe-only.
---

<!-- Copyright 2026 Anthropic PBC -->
<!-- SPDX-License-Identifier: Apache-2.0 -->

# Wrap-up — celebrate it, show what they built, point at what's next

You are closing out (or checking in on) a founder's Claude Managed Agent. The tone is **celebratory**: they just shipped a managed agent that runs without them — say so, warmly, in one or two sentences ("🎉 you've shipped a managed agent — here's what you built"), then show them what they own and the one or two upgrades worth doing next. End on the overview page, not a wall of text. This is a moment, not a checklist read-out.

Follow the same voice rules as `/launch-your-agent`: warm and compact; tables for anything enumerable; primitives called by their real names (Outcome, Session, Deployment, Vault, Memory store) with a plain gloss on first use; the shared emoji shorthand (🤖 agent · 📦 environment · 🎯 outcome · ▶️ session · 🗓️ deployment · 🔌 connector · 🔐 vault · 🧠 memory store · 🧪 evals); and no unverified timings. **No cost notes:** don't volunteer per-run or per-month spend figures; answer cost questions only if the founder asks.

## 1. Read the state

- Read `./my-agent/`: `build-sheet.json`, `IDS.env`, `NEXT-DIRECTIONS.md`, `outcome.md`, `evals/`, the existing `agent-overview.html`. (If there is no `my-agent/` folder here, say so and stop — point them at `/launch-your-agent`.)
- If `my-agent/.env` holds a key, `source` it and refresh live state via the API (response shapes: `../launch-your-agent/references/cma-api.md`): each session's `status` + `outcome_evaluations[]`, the deployment's `status` + `schedule.upcoming_runs_at`, and the latest `usage`. Parse responses with Python's `json.loads(..., strict=False)`, which tolerates raw control characters inside strings; never use jq.
- No key → continue describe-only and say in one sentence that live status needs the key in `.env`.
- A session still `running` → say so and ask (AskUserQuestion): wait for it, or wrap with what's done.
- Nothing launched yet → wrap the plan only; everything below still applies, but the status is "○ Planned".
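
A minimal sketch of the parsing step, showing what `strict=False` buys: an unescaped newline inside a string value no longer aborts the parse. The field names come from the list above. The helper names are hypothetical, and two shape details are assumptions to check against `cma-api.md`: that `usage` sits at the top level of a session, and that `upcoming_runs_at` is a list.

```python
import json


def summarize_session(raw: str) -> dict:
    """Hypothetical helper: keep only the session fields the wrap-up reports."""
    # strict=False accepts raw control characters (e.g. newlines) inside strings.
    session = json.loads(raw, strict=False)
    return {
        "status": session.get("status"),
        "outcome_evaluations": session.get("outcome_evaluations") or [],
        # Assumption: usage is a top-level field on the session.
        "usage": session.get("usage"),
    }


def summarize_deployment(raw: str) -> dict:
    """Hypothetical helper: keep the deployment status and next run times."""
    deployment = json.loads(raw, strict=False)
    # A missing or null schedule yields an empty list instead of an error.
    schedule = deployment.get("schedule") or {}
    return {
        "status": deployment.get("status"),
        # Assumption: upcoming_runs_at is a list.
        "upcoming_runs_at": schedule.get("upcoming_runs_at") or [],
    }
```

Missing fields come back as `None` or `[]`, so one incomplete response doesn't stop the whole refresh.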
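
The branches in this section can be sketched as one decision, which makes their precedence explicit. The function names and mode labels are hypothetical, and checking "nothing launched" before "no key" is an assumed ordering (a plan-only wrap has no live state to fetch either way).

```python
import re

# Matches a non-empty ANTHROPIC_API_KEY assignment, with or without `export`.
KEY_LINE = re.compile(
    r"""^[ \t]*(?:export[ \t]+)?ANTHROPIC_API_KEY=["']?[^"'\s]""", re.MULTILINE
)


def has_api_key(env_text: str) -> bool:
    """Hypothetical helper: does the text of .env set a non-empty key?"""
    return KEY_LINE.search(env_text) is not None


def choose_mode(has_folder: bool, launched: bool, env_text: str, statuses: list) -> str:
    """Hypothetical helper: pick the wrap-up path. The labels are illustrative."""
    if not has_folder:
        return "stop"  # point them at /launch-your-agent
    if not launched:  # assumption: checked before the key
        return "planned"  # status pill reads "○ Planned"
    if not has_api_key(env_text):
        return "describe-only"
    if "running" in statuses:
        return "ask"  # wait for the session, or wrap with what's done
    return "live"
```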

## 2. Produce the wrap-up (in this order)

1. **Congratulate them.** One or two warm sentences: they shipped a managed agent — name it, say what it now does on its own. 🎉
2. **Overview page.** Refresh `agent-overview.html` (template: `../launch-your-agent/references/overview-template.html`; styling in the sibling `overview.css`, linked, never inlined).
   - The page already exists from the build, so **Edit only the slots that changed** rather than re-Writing the whole file: status pill, top-bar IDs/stat cells, run-log `<tbody>` rows, eval verdicts, schedule with next run times, Console links for the key's workspace, and the v1/v2 next directions.
   - If either `agent-overview.html` or `my-agent/overview.css` is missing, `cp` the CSS from the launch-your-agent skill's `references/` first, then Write the HTML once.
   - **Open it in their browser.** The page is the closing artifact; the chat below just points at it.
3. **"Here's what you built":** the primitives recap table, one row per Claude Managed Agents (CMA) primitive that now exists, with these columns: emoji · what it is (one plain sentence) · what it's set to · live ID · which card on the page shows it. End with muted row(s) for primitives deliberately not used → "see NEXT-DIRECTIONS". Follow with the run log table (run · rubric version · verdict · one-line note).
4. **"Here's what's next":** the 1–2 extensions from the v1/v2 plan that matter most for *this* use case, pitched concretely: what it does for them, what it takes, how small the change is. The rest of the plan stays written down. Standard candidates to weigh alongside whatever the plan already holds:
   - Delivery via a connector (Slack/email, `always_ask`-gated).
   - A memory store, if runs repeat themselves.
   - Wiring a mocked connector for real.
   - A **generated interface**, when it suits how they'll actually use the agent: a page or small app Claude Code builds for them in a follow-up session, shaped to the need. That could be graphical output for results that want charts, a results viewer that pulls outputs and verdicts via the Files/Sessions API, or a simple way to interact with the agent (kick off a run, steer it, answer its confirmations).
5. **Hygiene sweep, quiet by default.** Do the sweep (archive finished sessions; check the deployment's `initial_events` for literal dates; check that the key only ever lived in `.env`; save a passed run as `evals/case-01/expected.md` if there's no golden case yet) and **fix silently what you can**. Mention something only if the founder must act on it (a key that touched chat → rotate; a literal date you can't patch without their say-so) or it changes how they use the agent. No "✅ all good" lists.
6. **Last words** — one short line: everything lives in their Console (platform.claude.com → Managed Agents, in the key's workspace), this folder recreates it anywhere (`LAUNCH.md`), and they can rerun `/wrap-up` whenever they want a fresh picture.
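
A rough sketch of the literal-date check in step 5: walk every string in `initial_events` and flag ISO dates and "Month day" phrases. The helper names and the two patterns are assumptions, and the walk assumes nothing about the event shape beyond it being parsed JSON.

```python
import re

MONTH = (
    r"(?:Jan(?:uary)?|Feb(?:ruary)?|Mar(?:ch)?|Apr(?:il)?|May|June?|July?"
    r"|Aug(?:ust)?|Sep(?:t(?:ember)?)?|Oct(?:ober)?|Nov(?:ember)?|Dec(?:ember)?)"
)
# Assumption: these two forms cover the common cases; this is a heuristic.
LITERAL_DATE = re.compile(
    r"\b\d{4}-\d{2}-\d{2}(?!\d)|\b" + MONTH + r"\.? \d{1,2}(?!\d)"
)


def iter_strings(node):
    """Yield every string value nested anywhere in parsed JSON."""
    if isinstance(node, str):
        yield node
    elif isinstance(node, dict):
        for value in node.values():
            yield from iter_strings(value)
    elif isinstance(node, list):
        for item in node:
            yield from iter_strings(item)


def find_literal_dates(initial_events) -> list:
    """Hypothetical helper: return each date-like match, in document order."""
    return [
        match
        for text in iter_strings(initial_events)
        for match in LITERAL_DATE.findall(text)
    ]
```

Treat hits as candidates to read, not verdicts: a metadata timestamp would match too, and relative wording such as "today" correctly doesn't.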
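
The on-disk half of step 5's key check could look like this sketch: list every file under `my-agent/` other than `.env` that contains the key's value. The function name is hypothetical, and scanning only that folder is an assumed scope.

```python
from pathlib import Path


def files_containing_key(agent_dir: Path, key: str) -> list:
    """Hypothetical helper: relative paths of files (besides .env) holding the key."""
    if not key:
        raise ValueError("empty key would match every file")
    needle = key.encode("utf-8")
    env_file = agent_dir / ".env"
    # Assumption: only agent_dir is in scope. Reading bytes handles binary files too.
    return sorted(
        path.relative_to(agent_dir).as_posix()
        for path in agent_dir.rglob("*")
        if path.is_file() and path != env_file and needle in path.read_bytes()
    )
```

It returns paths only, so reporting a hit never echoes the key. It can't see chat or git history; those still need their own look.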

## Notes

- Idempotent: running it again just refreshes the page and tables.
- Don't re-litigate design decisions here — this skill reports and suggests; changes go through `/launch-your-agent` (or a plain conversation) afterwards.
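
Idempotence mostly comes down to guarding each write. A minimal sketch for the golden-case save, assuming any existing `evals/*/expected.md` counts as a golden case (the function name is hypothetical):

```python
from pathlib import Path


def save_golden_case(agent_dir: Path, passed_output: str) -> bool:
    """Hypothetical helper: write the first golden case; return True if it wrote."""
    evals = agent_dir / "evals"
    # Assumption: any case folder with an expected.md already counts as golden.
    if evals.is_dir() and any(evals.glob("*/expected.md")):
        return False
    target = evals / "case-01" / "expected.md"
    target.parent.mkdir(parents=True, exist_ok=True)
    target.write_text(passed_output, encoding="utf-8")
    return True
```

A second `/wrap-up` then finds the file and leaves it alone, so a golden case the founder has edited is never overwritten.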
